# Self-hosted sandbox demos

This file is the runbook for the four poller demos, `docker/`,
`docker-memory/`, `archil/`, and `openshell/`, and for `openshell-policy/`,
which extends `openshell/`. The five webhook-started
providers (`cloudflare-containers/`, `cloudflare-worker/`, `daytona/`, `modal/`,
`vercel/`) share one agent and one environment, declared in `webhook-demo/`
and created with `ant apply --yes .` from that directory. Never run
`ant apply` from this directory: it walks into the poller demos and creates
their resources too, and later runs in every directory below find the
`claude-lock.json` it leaves here first. Each provider's README is its own
runbook: set up, deploy, register the `session.status_run_started` webhook in
the Console, test. The environment key and webhook secret go in the
provider's own secret store, never in a file here.
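
A quick way to catch that mistake is to look for a lockfile above the demo's
directory before applying. This is a minimal sketch: `stray_locks` is a
hypothetical helper, not part of `ant` or the demos, and it only reports what
it finds.

```shell
# Hypothetical helper: print every claude-lock.json in a directory above $1.
# The body is a subshell, so the cd calls do not move the caller.
stray_locks() (
  cd "$1" || exit 1
  while [ "$PWD" != / ]; do
    cd .. || exit 1
    if [ -f claude-lock.json ]; then
      printf '%s\n' "${PWD%/}/claude-lock.json"
    fi
  done
)
```

If `stray_locks docker` prints a path, show it to the user before running
`ant apply` in `docker/`.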

The Docker demos share one shape: a self-hosted environment is a work queue, the
host runs `ant beta:worker poll --on-work on-work.sh` with the environment
key, and `on-work.sh` starts one short-lived Docker container per claimed
session. In `docker/` the container runs `ant beta:worker run` with the
environment key. In `docker-memory/` the container runs the Python SDK's
`EnvironmentWorker` (`worker.py`) with only a per-session token, and the
session's memory store is mounted at `/mnt/memory/<slug>` and synced back.

`archil/` has the same host side (`on-work.py` instead of `on-work.sh`), but
instead of a local container it runs each session in an Archil persistent
sandbox with a shared EDGAR disk. See its README for the extra Archil
credentials, `pip install -r requirements.txt`, and the one-time
`python seed.py` data load.

`openshell/` has the same host side too, but its `on-work.sh` runs
`ant beta:worker run` in an NVIDIA OpenShell sandbox confined by
`policy.yaml` and pipes it the per-session token over stdin. The sandbox
belongs to the session: `on-work.sh` stops it when the worker exits and
restarts it for the session's next message.

`README.md` here and in each directory covers the design.
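
The `docker/` shape can be sketched in a few lines. This is not the demo's
`on-work.sh`: the function name and its arguments are the sketch's own, and it
leaves out however the real script tells the worker which session to serve.

```shell
# Hypothetical sketch of the per-session step in docker/.
# $1: session ID, $2: image name.
run_session() {
  session=$1
  image=$2
  echo "[on-work] session=$session (starting)" >&2
  # No -d: the caller stays attached until the worker exits.
  # "-e NAME" copies the value from the caller's environment, which keeps
  # the key off the command line.
  # SANDBOX_DOCKER_RUN_ARGS is unquoted on purpose, to split into words.
  # The per-session volume is named shs-ws-<session_id>.
  # No command after the image: its ENTRYPOINT is ant beta:worker run.
  docker run --rm \
    -e ANTHROPIC_ENVIRONMENT_KEY \
    -v "shs-ws-$session:/workspace" \
    ${SANDBOX_DOCKER_RUN_ARGS:-} \
    "$image"
}
```

`--rm` removes the container but not the named volume, so `/workspace`
outlives the container.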

## When the user asks to set one up, get it working, or debug it

For `openshell/`, read `openshell/setup-skill.md` first and walk the user
through it step by step. It has that demo's steps in order, the output to expect
from each, and where to find OpenShell's policy reference. For
`openshell-policy/`, get `openshell/` working, then follow the
`openshell-policy/` section at the end of this file. The debugging tables
below still apply.

1. **Invoke `/claude-api` first** for the Managed Agents reference (agents,
   environments, sessions, memory stores). Don't guess field names.
2. **Check the host**: `docker version` works for this user, `ant --version`
   is 2.0 or later, `jq` is on PATH, and either `ant auth status` shows a
   login or the user exports `ANTHROPIC_API_KEY` (the CLI does not read
   `.env` on its own). The Docker demos need nothing else on the host: the
   Python SDK only runs inside the `docker-memory/` image.
   `openshell/` needs more: Docker 28 or later, `openshell --version` prints
   0.1.x (0.0.x has a different CLI), and `openshell sandbox list` succeeds.
   Don't use `openshell status` as the gateway check: it exits 0 with no
   gateway configured. The `ant` that runs inside a sandbox is the copy in
   the image, which the Dockerfile pins. If `openshell` is missing, the
   demo's README has the pinned install command. Ask before you run it: it
   installs a system package and starts the gateway as a user service.
3. **`ant apply --yes .`** from the demo's directory creates the resources
   from `agents/*.md`, `environments/*.yaml`, and `memory_stores/*.yaml`,
   and records their IDs in `./claude-lock.json`. You have no terminal for
   its confirmation prompt, hence `--yes`. Run `ant apply --dry-run .` first
   if you want to show the user the plan. Re-running after a file edit
   updates the same resources in place as a new agent version. If it says
   `refusing to apply`, a resource was changed or archived in the Console:
   show the user the reason it printed before reaching for `--force`.
4. **The one step you can't do for the user**: the environment key. They
   mint it in the Console (Environments, the environment `ant apply` just
   created, Keys). Its `env_...` ID is in the apply output and in
   `claude-lock.json`. Then they `cp .env.example .env` and add
   `ANTHROPIC_ENVIRONMENT_KEY=...` to `.env` (the example line is commented
   out). Ask them to paste it there. Never echo it or log it.
5. **Start the sandbox side** with `./start.sh` and leave it running. It
   builds the image first. Healthy output ends with `polling env=env_...`.
   In `openshell/` it exits before the build if no gateway answers.
6. **Create a session from a second terminal** with the
   `ant beta:sessions create ... --initial-event ...` command from that
   demo's README (`docker-memory/` adds `--resource "{type: memory_store, ...}"`).
   The IDs come from `claude-lock.json` with the `jq` lines in that README,
   and `archil/` wraps the same thing in `./fanout.sh`. In `openshell/` keep
   the `session=$(...)` form: step 9 needs the ID.
7. **Watch it run** in the `start.sh` terminal: `[on-work] session=sesn_...
   (starting)`, then the container's own log (tool calls, and in the memory
   demo `downloaded N memories ... -> /mnt/memory/...`), then
   `session idle after end_turn ...; stopping` 60s after the agent finishes,
   and the container exits. One poller serves one session at a time (the CLI
   stops a work item when `on-work.sh` returns, so the script stays attached
   to the container). For concurrent sessions run more `start.sh` processes.
   In `openshell/` the first line is `[on-work] session=sesn_... work=sesn_...
   sandbox=shs-... (creating)`, or `(restarting)` for a later message to the
   same session, and the last is `[on-work] session=sesn_... worker exited
   rc=0, stopping shs-...`.
8. **Memory demo, prove persistence**: after the first container exits,
   create a second session asking what it remembers and confirm the recall
   in `ant beta:sessions:events list --session-id ...`. Server side:
   `ant beta:memory-stores:memories list --memory-store-id "$store" --view full`
   (`$store` as read from `claude-lock.json` in that README).
9. **OpenShell demo, check the policy held**: read the agent's report with
   the `ant beta:sessions:events list` command from its README. The writes to
   `/workspace` and `/tmp` succeed. `/etc/hi.txt` gets `Permission denied`,
   `example.com` gets `curl: (7) Failed to connect`, and `/v1/models` gets a
   403 with `"error":"policy_denied"`. Those three failures are the demo
   working, not bugs to fix. OpenShell's record of the two network denials:
   `openshell logs "$sandbox" --source sandbox -n 500 | grep -E 'ALLOWED|DENIED' | grep -v SSH:`
   (`$sandbox` as looked up in that README).
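
The checks in steps 2 and 9 can be scripted. This is a minimal sketch with
hypothetical helper names. It assumes the first number each version command
prints is the major version, and that the agent's report was saved to a file.
It leaves the `ant auth status` check for you to read.

```shell
# Hypothetical helper: the first number on stdin (assumed: the major version).
major_of() { grep -oE '[0-9]+' | head -n 1; }

# Hypothetical helper for step 2. Pass "openshell" for that demo's extra
# checks. The body is a subshell, so die ends the check, not the caller.
check_host() (
  die() { echo "$1" >&2; exit 1; }
  docker version >/dev/null 2>&1 || die 'docker does not work for this user'
  command -v jq >/dev/null 2>&1 || die 'jq is not on PATH'
  ant_major=$(ant --version | major_of)
  [ "${ant_major:-0}" -ge 2 ] || die 'ant 2.0 or later is required'
  [ "${1:-}" = openshell ] || exit 0
  docker_major=$(docker version --format '{{.Server.Version}}' | major_of)
  [ "${docker_major:-0}" -ge 28 ] || die 'Docker 28 or later is required'
  openshell --version | grep -qE '(^|[^0-9.])0\.1\.' ||
    die 'openshell 0.1.x is required'
  # sandbox list, not status: status exits 0 with no gateway configured.
  openshell sandbox list >/dev/null 2>&1 || die 'no gateway answered'
)

# Hypothetical helper for step 9: succeed only if the report in file $1 shows
# all three expected denials. It matches the bare word policy_denied.
policy_held() {
  for want in 'Permission denied' 'curl: (7) Failed to connect' policy_denied; do
    grep -qF -- "$want" "$1" || { echo "missing: $want" >&2; return 1; }
  done
}
```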

## Debugging

| Symptom | Cause and fix |
|---|---|
| Session sits in `running`, container log shows `tool 'repl' not owned by this runner` and nothing else happens | The agent isn't pinned to `tools: [{type: agent_toolset_20260401}]`. The file in `agents/` pins it. A hand-made agent may not. (A pinned agent can still log the odd `repl` line and carry on: that's fine.) |
| `on-work.sh` logs `carried no per-session secret` and exits 1 (memory demo, `openshell/`) | The environment issued no per-session token, so the sandbox would have no credential. Memory needs that token. Use `docker/` on that environment. |
| `sessions create --resource` returns 400 `resources are not supported with self-hosted environments` | The org doesn't have memory on self-hosted environments enabled yet. Nothing to fix locally. |
| Container log shows `failed to download skill` (memory demo) | Expected: the skills API takes the environment key, which this variant never puts in a container. See the README. |
| `start.sh` says `set ANTHROPIC_ENVIRONMENT_KEY` | Step 4 wasn't done: the key is neither in `.env` (uncommented) nor exported in that shell. |
| `start.sh` says `no environment ID` although `ant apply` ran and now reports `Everything is up to date` | `ant apply` was first run from another directory (the repo root, say), so `claude-lock.json` lives there and later runs walk up and adopt it. The scripts only read the lockfile beside them, so move that `claude-lock.json` into the demo directory. Its keys must read `./agents/...`. If they carry a longer path, archive those resources with `ant apply --prune` from the directory where the lockfile was created, then apply again from the demo directory. |
| A user set up `docker/` or `docker-memory/` earlier with `agents/setup.sh` and has `CLAUDE_*_ID` lines in `.env` | `start.sh` still honors `CLAUDE_ENVIRONMENT_ID`, so their environment and key keep working. `ant apply` can't adopt those resources: either keep using them (read the agent and store IDs from `.env` for `sessions create`), or archive them in the Console and `ant apply .` fresh, then mint a key for the new environment. |
| Poller gets 401 | The environment key doesn't belong to the environment in `claude-lock.json`, or `ANTHROPIC_BASE_URL` in `.env` points at a different API host than the one `ant apply` used (the lockfile's `origin.base_url`). |
| `ant apply` prints `tracks resources on workspace X, but the credentials in use target Y` | `claude-lock.json` was written with different credentials (another `ant` profile or org). Re-run with that profile (`--profile`), or delete the lockfile to create fresh resources in the current workspace. |
| Container can't reach a service on the host (rootless Docker) | `SANDBOX_DOCKER_RUN_ARGS="--add-host=host.docker.internal:host-gateway" ./start.sh` and address the host as `host.docker.internal`. |
| Disk fills with `shs-ws-*` / `shs-mem-ws-*` volumes | Per-session `/workspace` volumes are never removed automatically. Run `docker volume rm` on the ones that belong to dead sessions. |
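
Two of these rows can be checked without printing a secret or deleting
anything. A minimal sketch follows. Both function names are hypothetical, and
it assumes the key line in `.env` starts in the first column.

```shell
# Hypothetical helper: succeed if the key is exported, or set on an
# uncommented line of the env file ($1, default .env). Never prints the value.
has_env_key() {
  if [ -n "${ANTHROPIC_ENVIRONMENT_KEY:-}" ]; then
    return 0
  fi
  # Assumption: no leading whitespace before the name.
  grep -qE '^(export )?ANTHROPIC_ENVIRONMENT_KEY=.+' "${1:-.env}" 2>/dev/null
}

# Hypothetical helper: list workspace volumes that no container references.
unused_workspaces() {
  docker volume ls --quiet --filter dangling=true |
    grep -E '^shs-(mem-)?ws-' || true
}
```

An unreferenced volume may still belong to a session that is only idle, so
treat the list as candidates and confirm with the user before removing any.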

The remaining symptoms are specific to `openshell/`. The gateway's log is
`journalctl --user -u openshell-gateway` on Linux. Its config file is
`~/.config/openshell/gateway.toml`, which opens with `[openshell]` and
`version = 2`. Restarting the gateway stops every running sandbox, so do it
when no session is live.
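
If the file does not exist yet, the start of one that also pins the Docker driver
might look like this. `write_gateway_toml` is a hypothetical helper. With
gateway TLS on, the Docker driver also needs `guest_tls_ca`, `guest_tls_cert`
and `guest_tls_key` in `[openshell.gateway]`.

```shell
# Hypothetical helper: create gateway.toml, but never overwrite an existing one.
write_gateway_toml() {
  file=${1:-$HOME/.config/openshell/gateway.toml}
  if [ -e "$file" ]; then
    echo "$file exists, edit it by hand" >&2
    return 1
  fi
  mkdir -p "$(dirname "$file")" || return 1
  # With gateway TLS on, add guest_tls_ca, guest_tls_cert and guest_tls_key
  # under [openshell.gateway].
  cat >"$file" <<'EOF'
[openshell]
version = 2

[openshell.gateway]
compute_driver = "docker"
EOF
}
```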

| Symptom | Cause and fix |
|---|---|
| `start.sh` says `no OpenShell gateway answered` | `openshell sandbox list` failed. Run `openshell status` to see why. `No gateway configured.` means the CLI has none registered: `openshell gateway add https://127.0.0.1:17670 --local --name openshell`. If one is registered and doesn't answer, restart it with `systemctl --user restart openshell-gateway` (`brew services restart openshell` on macOS) and read its log. |
| Gateway log shows `Using compute driver driver=kubernetes`, then `sandboxes.agents.x-k8s.io is forbidden` | The host is itself a Kubernetes pod (a cloud dev environment, a CI runner). With no driver set the gateway tries Kubernetes, then Podman, then Docker, and it takes `KUBERNETES_SERVICE_HOST` in its environment to mean Kubernetes. Pin the driver: `compute_driver = "docker"` under `[openshell.gateway]` in `gateway.toml`, or `OPENSHELL_COMPUTE_DRIVER=docker` in the gateway's environment. Restart the gateway. |
| `on-work.sh` exits 1 about 15s after `(creating)` with `ControlSupervisorStartFailed: Docker supervisor exited before becoming ready` and `failed to connect to OpenShell server` | Rootless Docker. Each sandbox's supervisor container uses host networking and dials the gateway on `127.0.0.1`, which under rootless Docker is RootlessKit's loopback, not the host's. `openshell doctor check` passes anyway. What worked on the one rootless host tested: `grpc_endpoint = "https://10.0.2.2:17670"` under `[openshell.drivers.docker]` in `gateway.toml`, and `10.0.2.2` added to the server certificate with `openshell-gateway generate-certs --output-dir ~/.local/state/openshell/tls --server-san host.openshell.internal --server-san 10.0.2.2`, which logs `server TLS certificate refreshed for current SAN set`. Restart the gateway. It stays bound to `127.0.0.1`. The fix may not carry over: `10.0.2.2` reaches the host only when slirp4netns runs without `--disable-host-loopback`, and Docker's stock `dockerd-rootless.sh` normally passes that flag. That case is untested. |
| `sandbox create` fails with `IdentityResolutionFailed: descriptor error: workload identity must not contain UID or GID zero` | The image declares `USER root`, and OpenShell refuses to run a workload as root. Keep the Dockerfile's `USER sandbox`, or use another non-root user that owns `/workspace` (OpenShell never chowns it). |
| `sandbox create` fails with `name exceeds maximum length (N > 19)` | A sandbox name is at most 19 characters of `[a-z0-9-]`. `on-work.sh` spends them on `shs-` plus the last 15 characters of the session ID, and keeps the whole ID in the `session` label. A longer prefix has to take fewer characters of the ID. |
| Every bash call returns `bash: start bash pty: open /dev/ptmx: permission denied` while read, write, and grep still work | `/dev/ptmx` and `/dev/pts` are missing from `read_write` in `policy.yaml`. The worker runs bash on a pseudo-terminal and needs both. Put them back, then test with a new session: file rules are fixed once a sandbox has started. |
| Worker log shows `failed to download skill`, or `openshell logs` shows `DENIED` on `/v1/skills/...` or `/v1/memory_stores/...` | Expected: `policy.yaml` allows only the six routes a session with no skills and no memory store uses, and the demo does not cover either one. The worker carries on without the skill. Bake skill files into the image, and use `docker-memory/` for memory. |
| Every call the worker makes gets a 403 with `"error":"policy_denied"`, starting with the heartbeat | The sandbox was created from `policy.yaml` as it is on disk, with `SESSION_ID` and `ENVIRONMENT_ID` still in the paths. `on-work.sh` fills the two IDs in with `sed` before `sandbox create`. Do the same for a sandbox you create by hand. |
| `on-work.sh` logs `is in Error and cannot be stopped: deleting it, /workspace included`, or `is in Error, deleting it` on the next work item | The sandbox's main process (`sleep infinity`) died, most likely killed by the agent, which runs as the same user, or `sandbox create` failed after the gateway accepted it (an image it cannot pull). OpenShell can neither start nor stop a sandbox in `Error`, so the script deletes it. After a killed main process, the session's next message gets a new sandbox with an empty `/workspace`. After a failed create, the session is stuck (next row): fix the image and create a new session. |
| `ant beta:sessions:events send` returns 400 `waiting on responses to events [...]` for a `user.message` | `on-work.sh` exited non-zero on that session's work item, so nothing answered the agent's tool call and nothing retries it. Fix what `on-work.sh` logged, then create a new session. |
| `openshell policy update ... --wait` prints `Timeout waiting for policy version N to load` and exits 124 | The sandbox is stopped, as it always is starting about 60s after the agent's last turn. The change is saved anyway and loads at the next start. Leave `--wait` off unless a worker is up. |
| `curl` run through `openshell sandbox exec` gets `curl: (7) Failed to connect` even on one of the six routes | The network rule names `/usr/local/bin/ant`, so it covers `ant` and the processes `ant` starts. The agent's shell is a child of the worker. A command you `exec` is not. Test the network policy through a session. |
| `openshell sandbox exec` hangs in a script and `--timeout` never fires | When stdin is not a terminal, `sandbox exec` reads it to the end before it sends the request, so an inherited pipe that stays open blocks it forever. Add `</dev/null`, as `on-work.sh` does on its `pgrep` call. The other `openshell` subcommands do not read stdin. |
| Worker log shows `stream disconnected; reconnecting` about 10s after a sandbox starts, or right after `openshell policy update`, and `openshell logs` shows `DENIED api.anthropic.com:443 [reason:L7 tunnel closed before inspection because policy changed ...]` | Expected. OpenShell closes a sandbox's open connections whenever it loads a policy, and it does that once about 10s after every start. The worker reconnects its event stream and picks up any tool call it missed. |
| Stopped `shs-*` sandboxes pile up in `openshell sandbox list` | By design: stopping keeps `/workspace` for the session's next message, and nothing removes a sandbox afterward. `openshell sandbox delete $(openshell sandbox list --selector app=shs-openshell --names)` deletes them all, running ones included, along with their decision logs. Run it when no session is live. |
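
A sandbox created by hand needs a name that fits the limit and a policy with
both IDs filled in. This sketch uses hypothetical function names. It lowercases
the suffix and replaces other characters with `-` to keep the name within
`[a-z0-9-]`. The placeholders are bare words in `policy.yaml`.

```shell
# Hypothetical helper: "shs-" (4) plus the last 15 characters of the ID is 19.
sandbox_name() {
  # Lowercase, then map anything outside [a-z0-9-] to "-".
  suffix=$(printf '%s' "$1" | tail -c 15 | tr 'A-Z' 'a-z' |
    sed 's/[^a-z0-9-]/-/g')
  printf 'shs-%s\n' "$suffix"
}

# Hypothetical helper: print policy file $1 with session $2 and environment $3.
render_policy() {
  # The placeholders are the bare words, with no ${...} around them.
  sed -e "s/SESSION_ID/$2/g" -e "s/ENVIRONMENT_ID/$3/g" "$1"
}
```

Redirect `render_policy` to a temporary file rather than back onto
`policy.yaml`, which has to keep its placeholders for the next session.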

All four `start.sh` scripts, and `openshell-policy/start.sh`, deliberately
`unset ANTHROPIC_API_KEY ANTHROPIC_AUTH_TOKEN`: the sandbox host runs on the
environment key alone. Don't "fix" that.
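
A minimal sketch of that pattern, assuming `.env` is valid shell.
`start_poller` is a hypothetical name, and the sketch leaves out the image
build and the environment ID lookup that the real scripts do.

```shell
# Hypothetical helper. The body is a subshell, so the unset does not remove
# the user's own credentials from their terminal.
start_poller() (
  env_file=${1:-./.env}
  if [ -f "$env_file" ]; then
    set -a # export everything the file assigns
    . "$env_file" # assumption: the file is valid shell
    set +a
  fi
  # Unset after loading the file, so a key placed there is dropped too.
  unset ANTHROPIC_API_KEY ANTHROPIC_AUTH_TOKEN
  : "${ANTHROPIC_ENVIRONMENT_KEY:?set ANTHROPIC_ENVIRONMENT_KEY}"
  ant beta:worker poll --on-work on-work.sh
)
```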

## openshell-policy/

`openshell-policy/` extends `openshell/`: its `start.sh` runs
`openshell/on-work.sh` with `ON_WORK_HOOK=openshell-policy/dispatcher/hook.sh`,
which decides each session's policy. Get `openshell/` working first; the
OpenShell, Docker and gateway checks above all apply. Then, from
`openshell-policy/`:

1. **`make dev && make test`**: builds a venv with `agentpolicy` and the
   generated gRPC client, then runs the unit tests. The tests need no API
   access and no OpenShell, and they run `../openshell/on-work.sh` for real
   against a stub `openshell`.
   With `openshell-prover` on PATH, `tests/test_real_prover.py` runs too.
2. **`make keys && make check`**: signs the demo ceiling under `state/demo/`
   with a local key, then proves the `hello` profile inside it. `check`
   needs `openshell-prover` on PATH (it comes with OpenShell).
3. **`make apply ANT_FLAGS=--yes`** (not `ant apply .`, and `--yes` because
   you have no terminal for its prompt): the target applies `agents` and
   `environments` by name, because a plain `ant apply .` would mistake the
   skill files under `sandbox/` for skill resources. It then maps the worker
   environment to the `hello`
   profile. The user mints the environment key in the Console and puts it in
   `openshell-policy/.env`. Never echo it. If the user made their own
   self-hosted environment instead, add `ANTHROPIC_ENVIRONMENT_ID=env_...` to
   `.env` and map it: `.venv/bin/agentpolicy environment set env_... hello`.
4. **`make openshell-settings && make image`**: applies the gateway settings
   (proposals on, auto-approval off), then builds `openshell/`'s image and
   this one on top of it.
5. **Three long-running terminals**: `make dispatcher`, `make reviewer`,
   `make audit`. Healthy dispatcher output ends with `polling env=env_...`;
   the reviewer and the audit collector print one line and wait.
6. **`make enforce-check`** (optional, no API access): makes four requests
   from one throwaway sandbox and checks the gateway's own log for the four
   decisions a proof predicts.
7. **`make demo`**: example.com is approved then promoted, api.github.com is
   rejected as `outside_ceiling` (twice at most: the breaker stops a session
   at three rejections), a second session needs no proposal, and a shrink dry
   run follows. The rejection is the demo working. `make status` and
   `state/ledger.jsonl` show every decision.
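
Steps 1 to 4 split around the one thing only the user can do, minting the key.
A sketch of that split, with hypothetical function names and assuming it runs
from `openshell-policy/`:

```shell
# Hypothetical helper for steps 1 to 3. && stops at the first failure, so
# nothing is applied unless the tests and the proof pass.
setup_before_key() {
  make dev && make test &&
    make keys && make check &&
    make apply ANT_FLAGS=--yes
}

# Hypothetical helper for step 4. It checks that the env file ($1, default
# .env) has a key without printing it. Assumption: the line is not indented.
setup_after_key() {
  if ! grep -qE '^ANTHROPIC_ENVIRONMENT_KEY=.+' "${1:-.env}" 2>/dev/null; then
    echo 'ask the user to add the environment key first' >&2
    return 1
  fi
  make openshell-settings && make image
}
```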

On a Mac where endpoint security blocks OpenShell's binaries, follow the
README's "Running the gateway in Docker" section, which runs the gateway in a
container and everything else through `scripts/ops`. Commands that need the
user's API credentials (`make demo`, `make reviewer`,
`agentpolicy stop`/`resume`) take `OPS_ANT_PROFILE=1`; `make dispatcher`
never does.
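
That rule fits in a small wrapper. This is a sketch: both function names are
hypothetical, and it assumes `scripts/ops` takes the command to run as its
arguments, which the README should confirm.

```shell
# Hypothetical helper: succeed only for commands that need API credentials.
needs_ant_profile() {
  case "${1:-} ${2:-}" in
    'make demo' | 'make reviewer' | 'agentpolicy stop' | 'agentpolicy resume')
      return 0 ;;
    *) return 1 ;;
  esac
}

# Hypothetical wrapper. Assumption: scripts/ops runs its arguments. The body
# is a subshell, so an exported OPS_ANT_PROFILE is cleared for this call only.
ops() (
  unset OPS_ANT_PROFILE
  if needs_ant_profile "$@"; then
    export OPS_ANT_PROFILE=1
  fi
  scripts/ops "$@"
)
```

An allowlist keeps the default on the safe side: any command not named,
`make dispatcher` included, runs without the profile.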

| Symptom | Cause and fix |
|---|---|
| The dispatcher logs `[hook] ... no profile for environment env_...; refusing` | The environment is not in the operator's map. `agentpolicy environment set env_... <profile>`. Metadata on the session or agent never chooses a profile, by design. |
| The dispatcher logs `[hook] ... stopped (...); refusing` | A stop covers the session (`agentpolicy status` lists them). `agentpolicy resume` with the same scope lifts it, frees the work item the refusal left `stopping`, and interrupts the session so its next message runs. |
| `agentpolicy check` or the dispatcher says a ceiling is `not signed` or changed since it was signed | `policy/` changed after `make keys`. Run `make keys` again; it re-signs the demo copy. In production, the policy owner re-signs. |
| `make check` or `make sign` fails with `policy/ or agentpolicy.yaml changed since 'make keys' copied it` | The make targets read the demo's copy under `state/demo/`, which is now stale. `make keys` copies and signs again. |
| Any command exits 2 with `no config at ...` | agentpolicy refuses to run on defaults, which would read and write a ledger no dispatcher uses. Run it from `openshell-policy/`, or set `AGENTPOLICY_CONFIG` (the make targets set it to `state/demo/agentpolicy.yaml`). |
| The dispatcher logs `[hook] ... this session's agent reaches the network outside its sandbox: ...` | The agent has web tools, MCP servers or sub-agents, which the ceiling does not govern. Turn them off on the agent, or set `profiles.<name>.outside_routes: true` if the user accepts that. |
| The dispatcher logs `[hook] ... profile ... does not list agent agent_...` | `profiles.<name>.agents` is set and this agent is not in it. Add the ID, or send the agent's sessions to another environment. |
| `[on-work] ... the new sandbox's policy is not the one asked for; refusing` | The gateway added to the policy at create time (a gateway-wide policy, or a provider's rules) and the result does not prove inside the ceiling. `openshell sandbox get <name> --policy-only` shows what it holds. |
| Decisions in the ledger with code `gateway_draft` | OpenShell drafts a rule for every denied connection. They are rejected unread and do not count toward the breaker. Expected. |
| A proposal is escalated with code `revoked`, or `promote` skips a grant that `is in revoked.txt` | The profile's `revoked.txt` lists that host and port: a person or `shrink` took it away. Deleting the line gives it back; that is the user's call. |
| `make enforce-check` reports a missing decision | The gateway is not enforcing what the prover proved, or egress from this host intercepts TLS so no request-level decision is logged. Try `CHECK_URL=http://...` for a plain-HTTP host; if it still fails, do not trust proofs on this OpenShell version. |
| Every proposal is rejected with `proposals_disabled` | `profiles.<name>.proposals` is off in `agentpolicy.yaml`, the default for a profile not listed. Only the demo's `hello` has it on. |
| `make demo` stops at `no audit log for sesn_...` | `make audit` is not running, or not against this gateway. |
| `[on-work] ... cannot be used as it is`, then `replacing ..., /workspace included` | A reused or stopped sandbox no longer proves inside the ceiling, or a stop locked it down. Expected; the new sandbox starts from a freshly proved policy and an empty `/workspace`. |
| The dispatcher refuses a session after a prover result other than `exceeds_boundary`, and the sandbox is still there | `verify-sandbox` got no verdict, so it kept the sandbox and ran nothing. `error` or `inconclusive`: `openshell-prover` is missing from PATH or timed out. `unsupported`: the sandbox holds a rule that cannot be proved, most often one approved by hand; remove it with `openshell policy update`, or delete the sandbox and lose its `/workspace`. Then `agentpolicy resume --session sesn_...` frees the work item the refusal left `stopping` and interrupts the session, and its next message runs. |
| A proposal is left pending with `unenforced_rule`, or with `unproven` and `without enforced inspection` | The rule names a `protocol` without `enforcement: enforce`, or sets `tls: skip` or `allowed_ips`. Reject it with a reason (`openshell rule reject`), so the agent proposes it again with `enforcement: enforce`. If the rule is approved as it is, the sandbox no longer proves inside the ceiling and gets no worker at the session's next work item. |
| `agentpolicy stop` prints `THE STOP IS NOT RECORDED` | The ledger could not be written (a full disk, permissions). The sandboxes were still halted, but the dispatcher would serve those sessions again. Fix the disk and run the same stop again. |
| `agentpolicy stop` prints `recorded in ...` and exits 1 | The dispatcher already refuses the covered sessions. `a sandbox this stop covers may still be running`: the gateway did not answer; run the same stop again once `openshell sandbox list` works. `could not be sent user.interrupt`: the sandboxes are halted, and the API refused the interrupt (an archived session, say); the `halt` entries in the ledger say why. |
| `resume` says it is `not checking the Managed Agents API for stuck work items` | The process has no API credentials. Run it with `ant auth login` done (under `scripts/ops`, with `OPS_ANT_PROFILE=1`). |
