# Self-hosted sandboxes

Four demos of running managed-agent sessions on infrastructure you
control. All have the same shape: a self-hosted environment
(`config: {type: self_hosted}` in `environments/self-hosted.yaml`) is a work
queue rather than a sandbox template, a host process polls it with the
environment key, and each claimed session runs in its own short-lived
sandbox. The first two use plain Docker containers on the host, the third
uses Archil persistent sandboxes with a shared disk, and the fourth uses
NVIDIA OpenShell sandboxes governed by a policy file.
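A minimal sketch of that shape, to show why the environment behaves as a
queue. `WorkQueue`, `poll`, `launch`, and the key value are hypothetical
stand-ins, not the `ant` CLI or SDK API, and the loop is bounded so it ends.

```python
import time
from collections import deque
from typing import Callable, Optional


class WorkQueue:
    """Hypothetical in-memory stand-in for the environment's work queue."""

    def __init__(self, environment_key: str, session_ids: list[str]) -> None:
        self._key = environment_key
        self._pending = deque(session_ids)

    def claim(self, key: str) -> Optional[str]:
        # Only a holder of the environment key may claim work.
        if key != self._key:
            raise PermissionError("wrong environment key")
        # Claiming removes the session, so it is handed out only once.
        return self._pending.popleft() if self._pending else None


def poll(
    queue: WorkQueue,
    key: str,
    launch: Callable[[str], None],
    rounds: int,
    idle_sleep_s: float = 0.0,
) -> list[str]:
    """Claim at most one session per round and launch a sandbox for it."""
    launched = []
    for _ in range(rounds):  # a real poller would loop until stopped
        session_id = queue.claim(key)
        if session_id is None:
            time.sleep(idle_sleep_s)  # queue is empty, wait before retrying
            continue
        launch(session_id)  # hypothetical: start one short-lived sandbox
        launched.append(session_id)
    return launched


queue = WorkQueue("demo-key", ["session-a", "session-b"])
poll(queue, "demo-key", lambda s: print("launching", s), rounds=3)
```

In these terms, the demos differ mainly in what `launch` starts and in which
credential it hands to the sandbox.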

- [`docker/`](docker/) is the baseline, all `ant` CLI. The host runs
  `ant beta:worker poll` and each container runs `ant beta:worker run`.
  One credential, the environment key, is used everywhere, including inside
  the containers. An agent can read its container's environment, so in this
  variant the containers protect the host but do not protect sessions from
  each other.
- [`docker-memory/`](docker-memory/) adds a memory store. The host side is
  the same CLI poller, and the container runs the Python SDK's
  `EnvironmentWorker`, which downloads the session's memory store to
  `/mnt/memory/...`, syncs edits back, and exits. The environment key never
  enters a container: each one authenticates with a per-session token
  instead, so a session cannot reach another session's work or memories.
- [`archil/`](archil/) runs each session in an [Archil](https://archil.com)
  persistent sandbox (a microVM created through the Archil Python SDK) with
  a 70 GB SEC EDGAR data set mounted as a shared disk. The host side is the
  same CLI poller with a Python `on-work.py`. Every sandbox reads the same
  disk and checks out its own `reports/<session>/` directory for writing,
  so many analyst sessions run in parallel against one copy of the data.
- [`openshell/`](openshell/) runs each session in its own
  [NVIDIA OpenShell](https://docs.nvidia.com/openshell/latest/about/overview)
  sandbox, governed by `policy.yaml`: a filesystem allowlist and one network
  rule (six routes on `api.anthropic.com`). The host side is the same CLI
  poller, and the sandbox side is the CLI too, with no SDK worker.
  `ant beta:worker run` reads the per-session token from stdin through
  `--work-secret-file`, so the environment key never enters a sandbox.
  - [`openshell-policy/`](openshell-policy/) builds on `openshell/` through
    that demo's policy hook: each kind of agent gets a ceiling that a person
    signs, starts with the least access, and grows, promotes, and shrinks its
    network rules, with OpenShell's prover deciding every change. It adds a kill
    switch, a ledger of every policy decision, and a record of the connections
    OpenShell allowed and denied.
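The credential difference between `docker/` and `openshell/` can be sketched
with a plain child process standing in for the sandbox (a subprocess is not
an isolation boundary; it only shows what the worker can see). The variable
name `DEMO_ENVIRONMENT_KEY`, the helper names, and the secret values are
hypothetical.

```python
import json
import os
import subprocess
import sys

KEY_VAR = "DEMO_ENVIRONMENT_KEY"  # hypothetical variable name

# Stand-in worker: reports the key in its environment and any token on stdin.
WORKER = (
    "import json, os, sys; "
    "print(json.dumps({'env_key': os.environ.get(sys.argv[1]), "
    "'token': sys.stdin.read() or None}))"
)


def _run(env: dict[str, str], stdin_text: str) -> dict:
    result = subprocess.run(
        [sys.executable, "-c", WORKER, KEY_VAR],
        input=stdin_text,
        env=env,
        capture_output=True,
        text=True,
        check=True,
    )
    return json.loads(result.stdout)


def run_with_shared_key(environment_key: str) -> dict:
    # docker/-style: the environment key is part of the worker's environment.
    return _run({**os.environ, KEY_VAR: environment_key}, "")


def run_with_session_token(token: str) -> dict:
    # openshell/-style: drop the key and pass a per-session token on stdin.
    env = {k: v for k, v in os.environ.items() if k != KEY_VAR}
    return _run(env, token)


print(run_with_shared_key("demo-key"))
print(run_with_session_token("demo-token"))
```

In the first case anything the agent runs can read the key for the whole
queue; in the second the worker holds only a token for its own session.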

Five more variants are started by a webhook instead of a poller and run on
hosted compute from Cloudflare (two variants), Daytona, Modal, and Vercel.
Anthropic sends `session.status_run_started`, and a handler you deploy
verifies it, drains the environment's work queue, and starts one sandbox per
claimed session. The five share one agent and one self-hosted environment,
which `ant apply .` creates from [`webhook-demo/`](webhook-demo/). That
environment is separate from the poller demos', because an environment is one
queue, and a poller and a webhook handler on the same queue would compete for
its sessions.

The `webhook-demo/` files sit in their own directory, not in this one, for two
reasons. First, `ant apply` walks the directory it is given, so running it
here would also create the four poller demos' resources. Second, it writes
`claude-lock.json` beside the first directory it is run from, then finds that
file again from any directory below it, so a lockfile here would capture the
poller demos' IDs where their `start.sh` does not look. Each variant's README
is its own runbook: deploy, register the webhook, test.

- [`cloudflare-containers/`](cloudflare-containers/): a Worker starts a
  [Cloudflare Container](https://developers.cloudflare.com/containers/) per
  session running `ant beta:worker run`. As in `docker/`, the environment key
  goes into the container, so use it only when sessions trust each other.
- [`cloudflare-worker/`](cloudflare-worker/): no container. A Durable Object
  runs the TypeScript `SessionToolRunner` over an in-memory filesystem with a
  stub `bash`. Use it as the reference for passing your own tools to the runner.
- [`daytona/`](daytona/): a FastAPI app starts a [Daytona](https://www.daytona.io/)
  sandbox per session running the Python SDK worker.
- [`modal/`](modal/): a [Modal](https://modal.com) app starts a Modal Sandbox
  per session with a per-session Volume at `/workspace`, running the same
  Python SDK worker.
- [`vercel/`](vercel/): a Vercel Function starts a
  [Vercel Sandbox](https://vercel.com/docs/vercel-sandbox) per session running
  the TypeScript SDK worker.
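A minimal sketch of the verify, drain, start sequence these handlers share.
The `verify_event`, `claim` and `start_sandbox` callbacks are placeholders for
illustration; each variant's own code shows the real verification.

```python
from typing import Callable, Mapping, Optional


def handle_webhook(
    body: bytes,
    headers: Mapping[str, str],
    # hypothetical: the event name if the delivery verifies, else None
    verify_event: Callable[[bytes, Mapping[str, str]], Optional[str]],
    claim: Callable[[], Optional[str]],  # hypothetical: next session or None
    start_sandbox: Callable[[str], None],  # hypothetical: provider-specific
) -> tuple[int, list[str]]:
    """Return an HTTP status and the sessions that were started."""
    event_name = verify_event(body, headers)
    if event_name is None:
        return 401, []
    if event_name != "session.status_run_started":
        return 200, []  # acknowledge other events without doing anything
    started = []
    # Drain the queue: keep claiming until nothing is left.
    while (session_id := claim()) is not None:
        start_sandbox(session_id)
        started.append(session_id)
    return 200, started
```

Because this sketch drains the queue rather than acting on the event's own
session, a repeated delivery finds nothing left to claim and starts nothing.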

Memory stores mount at a fixed path on the sandbox filesystem, so two
sessions on one unvirtualized machine would read and overwrite each
other's memories. One container per session is the recommended way to run
more than one session per host once memory is attached. The
`docker-memory/` README covers the mechanics.
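A small sketch of that collision, modelling each filesystem as a temporary
directory. The file name `notes.md` and the helper names are hypothetical;
only the fixed `/mnt/memory` prefix comes from the demos.

```python
import tempfile
from pathlib import Path

# Same relative path for every session; notes.md is a hypothetical file name.
MEMORY_FILE = Path("mnt/memory/notes.md")


def write_memory(root: Path, text: str) -> None:
    target = root / MEMORY_FILE
    target.parent.mkdir(parents=True, exist_ok=True)
    target.write_text(text)


def what_a_reads(root_a: Path, root_b: Path) -> str:
    """Session A writes, session B writes, then A reads its memory back."""
    write_memory(root_a, "from session a")
    write_memory(root_b, "from session b")
    return (root_a / MEMORY_FILE).read_text()


with tempfile.TemporaryDirectory() as tmp:
    host = Path(tmp)
    # One machine, one filesystem: B's write replaces A's.
    shared = what_a_reads(host / "shared", host / "shared")
    # One filesystem per session, as with one container each.
    isolated = what_a_reads(host / "container-a", host / "container-b")

print(shared)  # from session b
print(isolated)  # from session a
```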

In all four poller demos, the resources are files: the agent under `agents/`, the
environment under `environments/`, and in `docker-memory/` the memory store
under `memory_stores/`.
[`ant apply .`](https://platform.claude.com/docs/en/cli-sdks-libraries/cli/apply)
creates them and records their IDs in `claude-lock.json`, which the scripts
read. After you edit a file, running it again updates the same resources.
The one manual step is the environment key, which you mint in the
Console for the environment `ant apply` created.
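A rough model of that lockfile behaviour, not the `ant` implementation. A
new lockfile lands in the starting directory, each ID is recorded under
`.resources["./<path>"].id`, and resource files are `.md` or `.yaml`; the
random IDs are stand-ins, and `find_lock` and `apply` are hypothetical names.

```python
import json
import uuid
from pathlib import Path

LOCK_NAME = "claude-lock.json"
RESOURCE_DIRS = {"agents", "environments", "memory_stores"}
RESOURCE_SUFFIXES = {".md", ".yaml"}


def find_lock(start: Path) -> Path:
    """Reuse the nearest lockfile at or above start, else pick one in start."""
    start = start.resolve()
    for directory in (start, *start.parents):
        candidate = directory / LOCK_NAME
        if candidate.is_file():
            return candidate
    return start / LOCK_NAME  # first run writes it here


def apply(root: Path) -> dict[str, str]:
    """Report create or update per resource file and record new IDs."""
    root = root.resolve()
    lock_path = find_lock(root)
    # Layout: {"resources": {"./relative/path.yaml": {"id": "resource id"}}}.
    lock = json.loads(lock_path.read_text()) if lock_path.is_file() else {"resources": {}}
    resources = lock["resources"]
    actions = {}
    for path in sorted(root.rglob("*")):  # walks every subdirectory
        if path.suffix not in RESOURCE_SUFFIXES or path.parent.name not in RESOURCE_DIRS:
            continue
        key = "./" + path.relative_to(lock_path.parent).as_posix()
        if key in resources:
            actions[key] = "update"  # known file, keep its existing ID
        else:
            resources[key] = {"id": uuid.uuid4().hex}  # stand-in for a server-issued ID
            actions[key] = "create"
    lock_path.write_text(json.dumps(lock, indent=2))
    return actions
```

Under this model, a first run in a parent directory pins the lockfile there,
and later runs inside a demo directory never write one of their own.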
