# EDGAR analysts on Archil

Run managed-agent sessions in [Archil](https://archil.com) persistent
sandboxes, with the whole SEC EDGAR insider-filing history mounted as a
directory. Ask for a profile of a company or a person, and an analyst agent
works on the data in place to map the insiders, their roles and trades over
time, and the other companies those people file at. Fan out one
analyst per subject: they all read the same disk and each writes its report
back to it.

The control plane is a normal self-hosted environment. A host process runs
`ant beta:worker poll`, and for each claimed session `on-work.py` creates an
Archil sandbox, mounts the disk at `/mnt/edgar` in shared mode, checks out a
per-session report directory, and runs `ant beta:worker run` there until the
session idles.

## How to use it

You need Python 3.10+ with the Archil SDK (`pip install -r requirements.txt`),
`jq`, and the [`ant` CLI](https://platform.claude.com/docs/en/cli-sdks-libraries/cli/quickstart)
2.0 or later (`brew install anthropics/tap/ant`), signed in with
`ant auth login`. From the Archil [console](https://console.archil.com) you
need a disk (use its `dsk-...` ID), an **API key** from the API keys page,
and a **Disk Token** from the disk's page.

To have Claude walk you through the setup:

```sh
cd managed-agents/self-hosted-sandboxes/archil
claude "help me set up and run this Archil EDGAR demo"
```

Or by hand, from this directory:

```sh
pip install -r requirements.txt
ant apply .            # creates the self-hosted environment + agent, records their IDs in claude-lock.json
cp .env.example .env
# Fill in .env: ANTHROPIC_ENVIRONMENT_KEY (Console -> Environments -> Keys),
# ARCHIL_API_KEY, ARCHIL_REGION, ARCHIL_DISK, ARCHIL_MOUNT_TOKEN, SEC_USER_AGENT
set -a; . ./.env; set +a
python seed.py         # loads the EDGAR data sets onto the disk (see below)
./start.sh             # polls the environment with 3 workers
```

[`ant apply`](https://platform.claude.com/docs/en/cli-sdks-libraries/cli/apply)
reads the agent from `agents/edgar-analyst.md`, whose frontmatter is the
configuration and whose prose is the system prompt that describes the
tables, and the environment from `environments/self-hosted.yaml`. It shows
the plan and creates both once you approve. To retune the analyst, edit its
file and run `ant apply` again: it publishes a new version of the same
agent, because `claude-lock.json` remembers which resources these files
became. This repository does not track that file, since every reader creates
their own resources. In a project of your own, commit it.
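
To see why the lock file matters, here is a minimal sketch of the
create-or-update decision. It is not how `ant apply` is implemented: the
`plan` function and the ID value are hypothetical. `claude-lock.json`
records each ID under `resources`, keyed by the file's path.

```python
def plan(files: list[str], lock: dict) -> dict[str, str]:
    """Hypothetical planner: decide what happens to each resource file."""
    # The lock's resources map a file path to an entry holding the resource's id.
    resources = lock.get("resources", {})
    return {
        path: f"update {resources[path]['id']}" if path in resources else "create"
        for path in files
    }


FILES = ["./agents/edgar-analyst.md", "./environments/self-hosted.yaml"]

# No lock entries yet: both resources are created.
first_run = plan(FILES, {})
# The agent file has a recorded ID (placeholder value): the same agent gets a new version.
second_run = plan(
    FILES, {"resources": {"./agents/edgar-analyst.md": {"id": "example-agent-id"}}}
)
```

Under this model, losing the lock file turns every update back into a
create, which is the reason to commit it in your own project.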

From another terminal, start one analyst per subject, a company or a
person:

```sh
./fanout.sh "Tesla" "Venture Global (NYSE: VG)" "Sanjit Biswas, CEO of Samsara"
```

Insider filings only cover SEC registrants. A private company can still
appear in the Form D data with its officers and directors, and the agent
says what the data cannot show.

`start.sh` streams every sandbox's log. When an analyst finishes, its
five-line summary is the last message in the session (`fanout.sh` prints
the command that shows it), and the full report is on the disk at
`reports/<session>/report.md`, readable from any machine that mounts the
disk.
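
A minimal sketch for collecting the reports from such a machine, assuming
the disk is mounted at `/mnt/edgar` as it is in the sandboxes. The
`list_reports` helper is hypothetical and not part of this demo.

```python
from pathlib import Path


def list_reports(mount: Path) -> dict[str, Path]:
    """Hypothetical helper: map each session to its report file."""
    # Layout on the disk: reports/<session>/report.md
    return {p.parent.name: p for p in sorted(mount.glob("reports/*/report.md"))}


if __name__ == "__main__":
    # Assumption: this machine mounts the disk at /mnt/edgar.
    for session, path in list_reports(Path("/mnt/edgar")).items():
        print(session, path)
```

A session directory with no `report.md` is skipped.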

## The data

`seed.py` starts with the SEC's
[insider transactions data sets](https://www.sec.gov/data-research/sec-markets-data/insider-transactions-data-sets):
every Form 3, 4, and 5 since 2006 as quarterly tab-separated tables, about
10 MB zipped and 100 MB unpacked per quarter, 80-odd quarters in all. Each
quarter's `REPORTINGOWNER.tsv` (who filed: CIK, name, relationship, title)
joins `SUBMISSION.tsv` (which company) and `NONDERIV_TRANS.tsv` (what they
traded) on `ACCESSION_NUMBER`, which is what lets an agent walk from a
person to their companies to the other people at those companies.
Re-runs only fetch missing quarters.
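
A minimal sketch of that walk over a single quarter, joining
`REPORTINGOWNER.tsv` to `SUBMISSION.tsv` on `ACCESSION_NUMBER`. The column
names `RPTOWNERCIK`, `RPTOWNERNAME`, and `ISSUERCIK` are assumptions to
check against the files' header rows, and both helpers are hypothetical.

```python
import csv
from pathlib import Path


def read_tsv(path: Path) -> list[dict[str, str]]:
    """Hypothetical helper: read a tab-separated table with a header row."""
    with path.open(newline="", encoding="utf-8", errors="replace") as f:
        # QUOTE_NONE keeps stray quote characters in names as literal text.
        return list(csv.DictReader(f, delimiter="\t", quoting=csv.QUOTE_NONE))


def co_insiders(quarter: Path, person_cik: int) -> dict[int, set[str]]:
    """Hypothetical helper: company CIK -> other filers at that company."""
    # Assumed columns: ISSUERCIK, RPTOWNERCIK, RPTOWNERNAME.
    # int() makes zero-padded and unpadded CIKs compare equal.
    issuer_of = {
        row["ACCESSION_NUMBER"]: int(row["ISSUERCIK"])
        for row in read_tsv(quarter / "SUBMISSION.tsv")
    }
    filings = [
        (int(row["RPTOWNERCIK"]), row["RPTOWNERNAME"],
         issuer_of.get(row["ACCESSION_NUMBER"]))
        for row in read_tsv(quarter / "REPORTINGOWNER.tsv")
    ]
    # First hop: the companies this person filed at.
    result: dict[int, set[str]] = {
        issuer: set()
        for cik, _, issuer in filings
        if cik == person_cik and issuer is not None
    }
    # Second hop: everyone else who filed at those companies.
    for cik, name, issuer in filings:
        if issuer in result and cik != person_cik:
            result[issuer].add(name)
    return result
```

`NONDERIV_TRANS.tsv` joins on the same key to add the trades, and a full
history repeats the walk over every quarter's directory.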

Two more quarterly series load the same way: the
[Financial Statement Data Sets](https://www.sec.gov/data-research/sec-markets-data/financial-statement-data-sets)
(every number in every 10-K and 10-Q since 2009, about 640 MB a quarter)
and the [Form D data sets](https://www.sec.gov/data-research/sec-markets-data/form-d-data-sets)
(private offerings since 2008, with the officers and directors of the
private companies raising money).

`seed.py` also loads EDGAR's two bulk indexes: `submissions.zip` (every
company's complete filing history, about a million JSON files, 5 GB) and
`companyfacts.zip` (every XBRL financial fact, 20k files, 18 GB). With
those, an agent can walk from an insider to the company's proxy statements
and 8-Ks, fetch the ones it needs from sec.gov, and compare the trades with
the financials. The full load is about 70 GB on the disk and takes an hour
or two. Setting `EDGAR_FROM=2021q1` starts the quarterly series at 2021 Q1,
which cuts them to about five years.
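
A rough sketch of where the total comes from, using the sizes quoted in
this section. It assumes `2025q4` is the last quarter, treats every quarter
as the same size, and leaves out Form D, whose size is not given. The
helpers are hypothetical and are not taken from `seed.py`.

```python
# First quarter and approximate MB per quarter (Form D omitted: size not given).
SERIES = {"insider": ("2006q1", 100), "financial": ("2009q1", 640)}
BULK_MB = 5_000 + 18_000  # submissions.zip + companyfacts.zip


def quarters(first: str, last: str) -> list[str]:
    """Hypothetical helper: every label such as '2021q1' from first to last."""
    def index(label: str) -> int:
        year, quarter = label.split("q")
        return int(year) * 4 + int(quarter) - 1

    return [f"{i // 4}q{i % 4 + 1}" for i in range(index(first), index(last) + 1)]


def estimate_gb(first: str, last: str = "2025q4") -> float:
    """Hypothetical helper. Assumption: 2025q4 is the last quarter."""
    total = BULK_MB
    for start, mb in SERIES.values():
        # Labels sort chronologically, so max() picks the later start.
        total += mb * len(quarters(max(first, start), last))
    return total / 1000


print(estimate_gb("2006q1"))  # 74.52
print(estimate_gb("2021q1"))  # 37.8
```

The first figure is in line with the 70 GB above. The two bulk indexes are
a fixed 23 GB, so a later start date only shrinks the rest.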

The SEC requires a `User-Agent` naming you on every download: set
`SEC_USER_AGENT` in `.env`.
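
A minimal sketch of attaching that header with the standard library. The
`sec_request` helper is hypothetical, and `seed.py` may download
differently. The SEC's guidance asks for a name plus a contact email.

```python
import os
import urllib.request


def sec_request(url: str) -> urllib.request.Request:
    """Hypothetical helper: build a request that identifies the caller."""
    agent = os.environ.get("SEC_USER_AGENT", "").strip()
    if not agent:
        # Fail before any network traffic rather than on a rejected download.
        raise RuntimeError("set SEC_USER_AGENT in .env")
    return urllib.request.Request(url, headers={"User-Agent": agent})
```

Pass the result to `urllib.request.urlopen` to fetch the file.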

## How it works

| File | What it does |
|---|---|
| `agents/edgar-analyst.md`, `environments/self-hosted.yaml` | The agent and the self-hosted environment, as files for `ant apply`. The system prompt describes the tables, and the agent pins `tools: [{type: agent_toolset_20260401}]`, the toolset `ant beta:worker run` serves. |
| `sandboxes.py` | Three helpers over the [Archil Python SDK](https://pypi.org/project/archil/): create a sandbox, run a command to completion over the sandbox's process API (a websocket that streams stdout and stderr back while the command runs, reattaching if the connection drops), stop and delete. Also the bootstrap script that installs `ant` and `archil` in a fresh sandbox. |
| `seed.py` | Creates one sandbox with an exclusive mount, then downloads and unpacks the three quarterly series and the two bulk indexes. |
| `on-work.py` | Runs once per claimed session: create a sandbox, `archil mount --shared`, `archil checkout reports/<session>`, `ant beta:worker run`, `checkin`, unmount, delete the sandbox. |
| `start.sh` | Launches `WORKERS` pollers (default 3). One poller serves one session at a time, because the CLI stops a work item when `on-work.py` returns. |
| `fanout.sh` | One session per argument, on the agent and environment recorded in `claude-lock.json`. |
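
The per-session sequence is three acquire/release pairs around the worker
run. A minimal sketch of that ordering, assuming teardown should also run
when a step fails: `serve_session` and its `step` callback are hypothetical,
the strings are labels rather than full commands, and `on-work.py` may
structure this differently.

```python
from contextlib import ExitStack
from typing import Callable


def serve_session(session: str, step: Callable[[str], None]) -> None:
    """Hypothetical outline: `step` stands in for running one action."""
    path = f"reports/{session}"
    with ExitStack() as stack:
        # Each release is registered only after its acquire succeeds, and
        # ExitStack runs the releases in reverse order, even on an exception.
        step("create sandbox")
        stack.callback(step, "delete sandbox")
        step("mount shared")
        stack.callback(step, "unmount")
        step(f"checkout {path}")
        stack.callback(step, f"checkin {path}")
        step("worker run")


serve_session("demo", print)
```

If the mount step fails, only the sandbox is deleted. If the worker run
fails, the path is still checked in before the unmount.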

Sandboxes start from the stock `python:3.13` image and install the two
CLIs at boot (about 30s). Archil publishes its client through an install
script pinned by `ARCHIL_CLIENT_VERSION`. Vendor the binary for production.

Shared mode is what lets many sandboxes read one disk at once: the mount is
read-only until a path is checked out, and `archil checkout` gives one
client exclusive write access to that path. Each session checks out only
its own `reports/<session>/`, so analysts never block each other and cannot
overwrite the data or each other's reports. Archil's
[sharing disks](https://docs.archil.com/concepts/sharing-disks) page covers
the model.

Credentials: the environment key claims work and goes into each sandbox for
`ant beta:worker run`, the Archil mount token goes into each sandbox for
`archil mount`, and the Archil API key stays on the host. An agent runs bash in
its sandbox and can read both the environment key and the mount token there,
so the sandboxes protect the host but do not protect sessions from each
other. Scope the mount token to a disk that holds nothing else.
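
One way to keep that split explicit is an allowlist. A minimal sketch
that picks the two credentials out of the host's environment by their
`.env` names; `sandbox_secrets` is hypothetical and the demo may
pass them another way.

```python
from collections.abc import Mapping

# The .env names of the two credentials that go into each sandbox.
SANDBOX_SECRETS = ("ANTHROPIC_ENVIRONMENT_KEY", "ARCHIL_MOUNT_TOKEN")


def sandbox_secrets(host_env: Mapping[str, str]) -> dict[str, str]:
    """Hypothetical helper: copy only the credentials a sandbox needs."""
    # ARCHIL_API_KEY is not listed, so it is never copied.
    # A missing credential raises KeyError.
    return {name: host_env[name] for name in SANDBOX_SECRETS}
```

An allowlist fails closed: a secret added to `.env` later stays on the host
until someone lists it.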

If `on-work.py` exits non-zero (bad disk ID, expired token), the poller
stops that work item and the session is not re-queued. Fix `.env` and
create a new session.
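
Since a failed session is not retried, a check before starting the pollers
can save a round trip. A minimal sketch with a hypothetical `preflight`
helper, assuming all six `.env` values are required. It catches empty values
and a malformed disk ID, but not an expired token.

```python
import os
from collections.abc import Mapping

# Assumption: every variable named in the setup steps is required.
REQUIRED = (
    "ANTHROPIC_ENVIRONMENT_KEY", "ARCHIL_API_KEY", "ARCHIL_REGION",
    "ARCHIL_DISK", "ARCHIL_MOUNT_TOKEN", "SEC_USER_AGENT",
)


def preflight(env: Mapping[str, str]) -> list[str]:
    """Hypothetical helper: return configuration problems, empty if none."""
    problems = [f"{name} is not set" for name in REQUIRED if not env.get(name)]
    disk = env.get("ARCHIL_DISK")
    # The disk is identified by its dsk-... ID.
    if disk and not disk.startswith("dsk-"):
        problems.append("ARCHIL_DISK should be a dsk-... ID")
    return problems


if __name__ == "__main__":
    for problem in preflight(os.environ):
        print(problem)
```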
