# Cloudflare Containers: one container per session, started by a webhook

Run managed-agent sessions in [Cloudflare Containers](https://developers.cloudflare.com/containers/).
A Worker (`src/index.ts`) receives Anthropic's `session.status_run_started`
webhook, verifies it with `client.beta.webhooks.unwrap()`, and drains the
self-hosted environment's work queue. For each claimed session it starts a
per-session container (`src/container.ts`, a Durable Object keyed by session
ID) whose entrypoint is `ant beta:worker run`. The CLI serves the session's
tools (`bash`, `read`, `write`, `edit`, `glob`, `grep`), heartbeats the
work-item lease, and exits 60s after the session idles.
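
A minimal sketch of what "keyed by session ID" buys you, assuming an in-memory
map in place of the Durable Object namespace. `Runner` and `RunnerRegistry` are
hypothetical names, not the code in `src/container.ts`.

```typescript
// Hypothetical record of one running container.
interface Runner {
  sessionId: string;
  command: string[];
}

// Hypothetical stand-in for the Durable Object namespace.
class RunnerRegistry {
  private readonly runners = new Map<string, Runner>();
  starts = 0; // how many containers were actually started

  // Return the session's container, starting one only if none exists yet.
  getOrCreate(sessionId: string): Runner {
    let runner = this.runners.get(sessionId);
    if (runner === undefined) {
      runner = { sessionId, command: ["ant", "beta:worker", "run"] };
      this.runners.set(sessionId, runner);
      this.starts += 1;
    }
    return runner;
  }
}
```

Because the key is the session ID, asking twice for the same session yields the
same container instead of a second one.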

The webhook is only a wake-up signal. Each delivery drains the queue (up to 25
items), so a later delivery picks up work whose own delivery was missed.
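
A minimal sketch of that drain loop, using the Worker's cap of 25 items per
delivery. `WorkItem`, `WorkQueue`, and `startContainer` are hypothetical
stand-ins rather than SDK types.

```typescript
// Hypothetical shapes; the real SDK types differ.
interface WorkItem {
  id: string;
  sessionId: string;
}

interface WorkQueue {
  poll(): Promise<WorkItem | null>; // null when nothing is queued
  ack(id: string): Promise<void>;
}

const MAX_ITEMS_PER_DELIVERY = 25;

// Claim queued work until the queue is empty or the cap is reached.
// Takes no webhook payload: the delivery only triggers the loop.
async function drain(
  queue: WorkQueue,
  startContainer: (item: WorkItem) => Promise<void>,
): Promise<number> {
  let claimed = 0;
  while (claimed < MAX_ITEMS_PER_DELIVERY) {
    const item = await queue.poll();
    if (item === null) break;
    await queue.ack(item.id);
    await startContainer(item);
    claimed += 1;
  }
  return claimed;
}
```

The queue, not the payload, decides what runs. With 30 items queued, one
delivery claims 25 and the next claims the remaining 5.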

## One key, shared trust

`ant beta:worker run` has no per-session credential, so the Worker passes the
**environment key** into every container. The agent runs arbitrary bash, so it
can read that key, and the key can claim any session's work in the
environment. The containers protect Cloudflare's hosts from the agent; they do
not protect sessions from each other. Use this variant only when every session
in the environment trusts every other. The default fails closed: the Worker
force-stops and refuses every work item
until you set `ALLOW_ENVIRONMENT_KEY_IN_SANDBOX = "true"` in `wrangler.toml`, the
same switch the sibling providers use for their fallback. Once it is on, the
Worker logs a warning each time it starts a container.
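
A minimal sketch of that gate. `decide` and `Decision` are hypothetical.

```typescript
interface SandboxEnv {
  ALLOW_ENVIRONMENT_KEY_IN_SANDBOX?: string; // var from wrangler.toml
  ANTHROPIC_ENVIRONMENT_KEY: string; // secret from `wrangler secret put`
}

// Hypothetical result type for one claimed work item.
type Decision =
  | { action: "force-stop" }
  | { action: "start"; environmentKey: string };

function decide(
  env: SandboxEnv,
  warn: (message: string) => void = console.warn,
): Decision {
  // Refuse until the var is set to "true".
  if (env.ALLOW_ENVIRONMENT_KEY_IN_SANDBOX !== "true") {
    return { action: "force-stop" };
  }
  warn("passing the environment key into a container the agent can read");
  return {
    action: "start",
    environmentKey: env.ANTHROPIC_ENVIRONMENT_KEY,
  };
}
```

With an exact match, an unset or mistyped var never exposes the key.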

[`../cloudflare-worker/`](../cloudflare-worker/) keeps the key out of anything
the agent can read, and [`../modal/`](../modal/), [`../daytona/`](../daytona/),
[`../vercel/`](../vercel/), and [`../docker-memory/`](../docker-memory/) give
each sandbox a per-session token instead.

## How to use it

Needs Node 20+, a Cloudflare account with Containers enabled, `jq`, and the
[`ant` CLI](https://platform.claude.com/docs/en/cli-sdks-libraries/cli/quickstart)
2.0 or later. Run `ant auth login` once, or export `ANTHROPIC_API_KEY` in your
shell.

One-time setup, from `managed-agents/self-hosted-sandboxes/webhook-demo/`:

```sh
ant apply .          # creates the self-hosted environment + demo agent, records their IDs in claude-lock.json
jq -r '.resources["./environments/webhook-demo.yaml"].id' claude-lock.json    # the env_... ID the next step needs
# Mint a key for that environment in the Console (Environments -> it -> Keys)
```

[`ant apply`](https://platform.claude.com/docs/en/cli-sdks-libraries/cli/apply)
reads the agent from `agents/webhook-demo.md` and the environment from
`environments/webhook-demo.yaml`, shows the plan, and creates both once you
approve. The five webhook-started providers share that one directory, so run
`ant apply` once, no matter which of them you deploy.

Deploy:

```sh
cd cloudflare-containers
npm install
# put the env_... ID from the setup step into wrangler.toml as ANTHROPIC_ENVIRONMENT_ID
npx wrangler secret put ANTHROPIC_ENVIRONMENT_KEY
npx wrangler secret put ANTHROPIC_WEBHOOK_SECRET    # any placeholder for now
npx wrangler deploy                                 # prints https://self-hosted-sandbox-containers.<you>.workers.dev
```

Register that URL in the Console (Manage -> Webhooks) for the event
`session.status_run_started`, in the same workspace as the environment. Copy
the `whsec_...` secret it issues and set it for real:

```sh
npx wrangler secret put ANTHROPIC_WEBHOOK_SECRET
```

Test, from this directory. The lockfile keys each resource's ID by the path of
the file that declares it:

```sh
lock=../webhook-demo/claude-lock.json
agent=$(jq -r '.resources["./agents/webhook-demo.md"].id' "$lock")
environment=$(jq -r '.resources["./environments/webhook-demo.yaml"].id' "$lock")
ant beta:sessions create --agent "$agent" --environment-id "$environment" \
  --initial-event '{type: user.message, content: [{type: text, text: "Which tools do you have? Try each one."}]}'
# tail streams live logs only, so start it in a second terminal before creating the session
npx wrangler tail    # [webhook] polled work=... then the container's own JSON log
```

## How it works

| File | What it does |
|---|---|
| `src/index.ts` | The Worker. POST only, 1 MiB body cap, signature check, then poll → ack until the queue is empty (25 items at most). Skips any work item whose environment or ID shape is wrong. |
| `src/container.ts` | `SandboxContainer`, the Durable Object that owns one container. It streams the session's status to renew Cloudflare's `sleepAfter`, so Cloudflare does not reclaim the VM under a live `ant beta:worker run`. |
| `container/Dockerfile` | `debian:12-slim` + `ant` (pinned by `ARG ANT_VERSION`) + `rg`/`git`/`curl`/`jq`, running as a non-root `sandbox` user. `ENTRYPOINT ant beta:worker run`. |
| `wrangler.toml` | Bindings, the container image, `max_instances`, and the two non-secret vars (`ANTHROPIC_ENVIRONMENT_ID`, `ALLOW_ENVIRONMENT_KEY_IN_SANDBOX`). `ssh = { enabled = true }` lets you `wrangler containers ssh` into a runner while debugging. Turn it off for any real deployment. |
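
The checks listed for `src/index.ts` can be sketched as two small functions.
The function names are hypothetical, `hasValidIdShape` stands in for the
Worker's ID shape check, and `verify` is a hypothetical stand-in for the
`client.beta.webhooks.unwrap()` signature check.

```typescript
const MAX_BODY_BYTES = 1024 * 1024; // 1 MiB

// Return the reason to reject, or null if the request may proceed.
// Cheap checks run before the signature check.
function rejectReason(
  method: string,
  body: Uint8Array,
  verify: (body: Uint8Array) => boolean, // hypothetical signature check
): string | null {
  if (method !== "POST") return "not POST";
  if (body.byteLength > MAX_BODY_BYTES) return "body too large";
  if (!verify(body)) return "bad signature";
  return null;
}

// True only for work from the configured environment with a well-formed ID.
function isExpectedWork(
  item: { id: string; environmentId: string },
  environmentId: string,
  hasValidIdShape: (id: string) => boolean, // hypothetical ID shape check
): boolean {
  return item.environmentId === environmentId && hasValidIdShape(item.id);
}
```

This sketch takes an already-buffered body for brevity. Enforcing the cap while
reading the stream avoids buffering an oversized request at all.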

The CLI owns the idle policy. With `--max-idle 60s` it exits 60s after a
`session.status_idle` event with `stop_reason: end_turn`, and any other event
resets the clock. The Durable Object owns the Cloudflare container's lifetime.

Deliveries are deduplicated on the event ID in the isolate's memory, with
"handled" and "in flight" tracked separately. That is best effort: Cloudflare
may serve a retry from another isolate. Nothing depends on it, because claiming
a work item is atomic on the server and a session's container is get-or-create.
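
A minimal sketch of why the two states are worth tracking separately.
`DeliveryLog` is a hypothetical name.

```typescript
type Verdict = "process" | "in-flight" | "handled";

// Hypothetical per-isolate dedupe state; lost when the isolate is recycled.
// Unbounded here for brevity; a long-lived version would evict old IDs.
class DeliveryLog {
  private readonly handled = new Set<string>();
  private readonly inFlight = new Set<string>();

  // Mark the event in flight unless it is already running or done.
  begin(eventId: string): Verdict {
    if (this.handled.has(eventId)) return "handled";
    if (this.inFlight.has(eventId)) return "in-flight";
    this.inFlight.add(eventId);
    return "process";
  }

  // Only success is remembered, so a retry after failure runs.
  finish(eventId: string, ok: boolean): void {
    this.inFlight.delete(eventId);
    if (ok) this.handled.add(eventId);
  }
}
```

A single "seen" set would drop the retry of a delivery that failed halfway.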

Anyone who can create a session in your workspace with this `environment_id`
gets a container on your Cloudflare bill. The environment is the unit of trust.
