# Cloudflare Worker: the tool runner in a Durable Object, no container

This variant has the same webhook → drain the queue → per-session runner shape
as [`../cloudflare-containers/`](../cloudflare-containers/), but no container.
The runner is a Durable Object (`src/runner.ts`) running the
TypeScript SDK's `client.beta.sessions.events.toolRunner()` against an
in-isolate fake filesystem (`src/tools.ts`). `read`, `write`, `edit`, `glob`,
and `grep` work on a `Map<string, string>` held in the Durable Object. `bash`
returns a "not available" stub.
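
The drain step can be sketched as a bounded poll → ack loop. This is a minimal
sketch, not the code in `src/index.ts`. `WorkItem`, `WorkQueue`, `drain`,
`startRunner`, and `hasValidIdShape` are hypothetical stand-ins. Only the
25-item cap and the two skip checks come from this README.

```typescript
// Hypothetical types: stand-ins for the work-queue calls, not the SDK's API.
interface WorkItem {
  id: string;
  environmentId: string;
  sessionId: string;
}
interface WorkQueue {
  poll(): Promise<WorkItem | null>; // null once the queue is empty
  ack(id: string): Promise<void>;
}

const MAX_ITEMS = 25; // most items one delivery will poll

// Returns how many runners were started.
async function drain(
  queue: WorkQueue,
  environmentId: string,
  hasValidIdShape: (item: WorkItem) => boolean,
  startRunner: (sessionId: string) => Promise<void>,
): Promise<number> {
  let started = 0;
  // Skipped items count toward the cap, so the loop always terminates.
  for (let i = 0; i < MAX_ITEMS; i++) {
    const item = await queue.poll();
    if (item === null) break;
    if (item.environmentId !== environmentId) continue;
    if (!hasValidIdShape(item)) continue;
    await queue.ack(item.id);
    await startRunner(item.sessionId);
    started++;
  }
  return started;
}
```

The cap bounds the work a single delivery can do, however long the queue is.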

This is the library-usage reference for the lower-level `SessionToolRunner`:
you pass your own tools, and your code owns the work item's heartbeat and
force-stop. `EnvironmentWorker` composes all of that for you, but it pulls in
the Node-only `agent-toolset/node` module, which a Workers isolate cannot run.
For a real shell, use the Containers, Vercel, Modal, or Daytona variant.
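
Owning the heartbeat and the force-stop amounts to wrapping the runner in a
timer and a `finally`. A minimal sketch, with a hypothetical `WorkLease`
interface in place of the real SDK calls. `runWithLease` is also hypothetical.

```typescript
// Hypothetical interface: stands in for the SDK's heartbeat and stop calls.
interface WorkLease {
  heartbeat(): Promise<void>;
  forceStop(): Promise<void>;
}

async function runWithLease(
  lease: WorkLease,
  run: () => Promise<void>,
  intervalMs: number,
): Promise<void> {
  // Heartbeat in parallel with the run.
  const timer = setInterval(() => {
    lease.heartbeat().catch((err) => console.error(err));
  }, intervalMs);
  try {
    await run();
  } finally {
    // Reached on success or error, so the work item is always stopped.
    clearInterval(timer);
    await lease.forceStop();
  }
}
```

In a Durable Object, the returned promise is what you would hand to
`ctx.waitUntil` so the request can return while the run continues.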

## Where the key lives

The environment key stays in the Worker and the Durable Object, which is code
you wrote. The agent cannot read it: its bash is a stub and its filesystem is a
`Map`. No org API key is involved anywhere.
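
One way to see the boundary: if the tools close over the `Map` and nothing
else, no tool call has a route to the key. A minimal sketch with plain
functions in place of the real tool definitions. `FakeTool`, `makeTools`, the
input field names, and the result strings are hypothetical.

```typescript
// Hypothetical tool shape: string inputs in, string result out.
type FakeTool = (input: Record<string, string>) => string;

// Takes only the Map. The Worker's secrets are never passed in.
function makeTools(files: Map<string, string>): Record<string, FakeTool> {
  return {
    read: ({ path }) => files.get(path) ?? `error: ${path} not found`,
    write: ({ path, content }) => {
      files.set(path, content);
      return `wrote ${path}`;
    },
    edit: ({ path, oldText, newText }) => {
      const text = files.get(path);
      if (text === undefined || !text.includes(oldText)) {
        return `error: no match in ${path}`;
      }
      // Replaces the first match. The callback keeps "$&" in newText literal.
      files.set(path, text.replace(oldText, () => newText));
      return `edited ${path}`;
    },
    bash: () => "bash is not available",
  };
}

const tools = makeTools(new Map<string, string>());
// A path is only a Map key, so a host path resolves to nothing.
console.log(tools.read({ path: "/proc/self/environ" }));
// error: /proc/self/environ not found
```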

## How to use it

Needs Node 20+, a Cloudflare account, `jq`, and the
[`ant` CLI](https://platform.claude.com/docs/en/cli-sdks-libraries/cli/quickstart)
2.0 or later. Run `ant auth login` once (or export `ANTHROPIC_API_KEY` in your
shell).

One-time setup, from `managed-agents/self-hosted-sandboxes/webhook-demo/`:

```sh
ant apply .          # creates the self-hosted environment + demo agent, records their IDs in claude-lock.json
jq -r '.resources["./environments/webhook-demo.yaml"].id' claude-lock.json    # the env_... ID the next step needs
# Mint a key for that environment in the Console (Environments -> that environment -> Keys)
```

[`ant apply`](https://platform.claude.com/docs/en/cli-sdks-libraries/cli/apply)
reads the agent from `agents/webhook-demo.md` and the environment from
`environments/webhook-demo.yaml`, shows the plan, and creates both once you
approve. The five webhook-started providers share that one directory, so run
it once no matter which of them you deploy.

Deploy:

```sh
cd cloudflare-worker
npm install
# put the env_... ID from the setup step into wrangler.toml as ANTHROPIC_ENVIRONMENT_ID
npx wrangler secret put ANTHROPIC_ENVIRONMENT_KEY
npx wrangler secret put ANTHROPIC_WEBHOOK_SECRET    # any placeholder for now
npx wrangler deploy                                 # prints https://self-hosted-sandbox-worker.<you>.workers.dev
```

Register that URL in the Console (Manage -> Webhooks) for the event
`session.status_run_started`, in the same workspace as the environment. Copy
the `whsec_...` secret it issues and set it for real:

```sh
npx wrangler secret put ANTHROPIC_WEBHOOK_SECRET
```

Test, from this directory. The lockfile keys each ID by the file that declares
the resource:

```sh
lock=../webhook-demo/claude-lock.json
agent=$(jq -r '.resources["./agents/webhook-demo.md"].id' "$lock")
environment=$(jq -r '.resources["./environments/webhook-demo.yaml"].id' "$lock")
ant beta:sessions create --agent "$agent" --environment-id "$environment" \
  --initial-event '{type: user.message, content: [{type: text, text: "Write hello.txt, read it back, then grep it."}]}'
# tail streams live logs only, so start it in a second terminal before creating the session
npx wrangler tail    # [webhook] polled work=... then [runner] dispatched tool=write ...
```

## How it works

| File | What it does |
|---|---|
| `src/index.ts` | The Worker. POST only, 1 MiB body cap, signature check, then poll → ack until the queue is empty (25 items at most). Skips any work item whose environment or ID shape is wrong. |
| `src/runner.ts` | `SandboxRunner`, one Durable Object per session. Runs `toolRunner()` detached with `ctx.waitUntil`, heartbeats the lease in parallel, and force-stops the work item on exit. |
| `src/tools.ts` | Six `betaZodTool` definitions over the fake filesystem, in the same shape `client.beta.messages.toolRunner` accepts. `glob` and `grep` compile a `RegExp` from text the model wrote, so pattern length and match count are capped. |
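
The two caps on `grep` might look like the sketch below. It is not the code in
`src/tools.ts`: `grepFiles` and its `path:line:text` output format are
hypothetical, and the caller passes both limits.

```typescript
// Hypothetical helper: line-by-line search over the in-memory filesystem.
function grepFiles(
  files: Map<string, string>,
  pattern: string,
  maxPatternLength: number,
  maxMatches: number,
): string[] {
  if (pattern.length > maxPatternLength) {
    throw new Error(`pattern longer than ${maxPatternLength} characters`);
  }
  // Throws SyntaxError on an invalid pattern. No "g" flag, so test() keeps
  // no state between lines.
  const re = new RegExp(pattern);
  const matches: string[] = [];
  for (const [path, text] of files) {
    const lines = text.split("\n");
    for (let i = 0; i < lines.length; i++) {
      if (!re.test(lines[i])) continue;
      matches.push(`${path}:${i + 1}:${lines[i]}`);
      if (matches.length >= maxMatches) return matches; // stop at the cap
    }
  }
  return matches;
}

console.log(grepFiles(new Map([["hello.txt", "hello\nworld"]]), "^wor", 10, 5)[0]);
// hello.txt:2:world
```

The caps bound pattern size and output size, not match time: a short pattern
such as `(a+)+$` can still backtrack heavily on the wrong input.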

Idle policy is the SDK default: the runner exits 60s after
`session.status_idle` with `stop_reason: end_turn`, and any other event resets
the clock.
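
The SDK applies this policy itself, so the sketch below only models it.
`makeIdleTimer` and the simplified `SessionEvent` type are hypothetical.

```typescript
// Hypothetical, simplified event shape: not the SDK's type.
interface SessionEvent {
  type: string;
  stop_reason?: { type: string };
}

// Returns a handler to call on every session event.
function makeIdleTimer(
  onExit: () => void,
  idleMs = 60_000,
): (event: SessionEvent) => void {
  let timer: ReturnType<typeof setTimeout> | undefined;
  return (event) => {
    // Any other event resets the clock.
    clearTimeout(timer);
    timer = undefined;
    // Only an idle event that ended the turn arms a new countdown.
    if (event.type === "session.status_idle" && event.stop_reason?.type === "end_turn") {
      timer = setTimeout(onExit, idleMs);
    }
  };
}
```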

Deliveries are deduplicated on the event ID in the isolate's memory, with
"handled" and "in flight" tracked separately. That is best effort: Cloudflare
may serve a retry from another isolate. Correctness does not depend on the
deduplication, because claiming a work item is atomic on the server and a
session's runner is get-or-create.
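
A minimal sketch that tracks the two states in separate sets and counts an
event as handled only after its handler succeeds. `handleOnce` and its return
values are hypothetical.

```typescript
// Module scope, so both sets live and die with the isolate.
const handled = new Set<string>();
const inFlight = new Set<string>();

// Hypothetical helper: runs the handler unless this event ID already
// succeeded or is still running in this isolate.
async function handleOnce(
  eventId: string,
  handler: () => Promise<void>,
): Promise<"done" | "duplicate" | "busy"> {
  if (handled.has(eventId)) return "duplicate";
  if (inFlight.has(eventId)) return "busy";
  inFlight.add(eventId);
  try {
    await handler();
    handled.add(eventId); // skipped if the handler throws
    return "done";
  } finally {
    inFlight.delete(eventId);
  }
}
```

In this sketch, a delivery that fails ends up in neither set, so a retry runs
the handler again instead of being dropped as a duplicate.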

The filesystem lives in the Durable Object's memory. It is gone when the
object is evicted, so treat this variant as a reference for the runner API, not
as somewhere to keep work.
