# Daytona: one sandbox per session, started by a webhook

Run managed-agent sessions in [Daytona](https://www.daytona.io/) sandboxes.
`daytona_webhook.py` is a FastAPI app. It receives Anthropic's
`session.status_run_started` webhook, verifies it with
`client.beta.webhooks.unwrap()`, drains the self-hosted environment's work
queue with `client.beta.environments.work.poller(drain=True, auto_stop=False)`,
and for each claimed session creates a Daytona sandbox, uploads
`sandbox_runner.py`, and starts it. Daytona sandboxes are full Linux
containers, so the default toolset (`bash`, `read`, `write`, `edit`, `glob`,
`grep`) works unchanged.

`sandbox_runner.py` is an identical copy of the one in [`../modal/`](../modal/),
whose README explains what it does and how to customize its tools.

The webhook is only a wake-up signal. Each delivery drains everything that is
queued, so one delivery picks up the work from any earlier deliveries that were
missed.
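
A minimal sketch of that recovery, assuming an in-memory `deque` in place of
the server-side work queue. `drain`, `spawn`, and the session names are
hypothetical; the real app uses the SDK poller instead of this loop.

```python
from collections import deque
from collections.abc import Callable


def drain(queue: deque[str], spawn: Callable[[str], None]) -> int:
    """Hypothetical: start every queued session, not just the one announced."""
    count = 0
    while queue:
        spawn(queue.popleft())
        count += 1
    return count


# Assumption: three sessions were queued but only one webhook got through.
queue = deque(["session-a", "session-b", "session-c"])
started: list[str] = []
drain(queue, started.append)
print(started)  # ['session-a', 'session-b', 'session-c']
```

`drain` takes nothing from the webhook body, so it does not matter which of the
three deliveries arrived.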

## Where the key lives

The environment key stays on the host that runs `daytona_webhook.py`. The
agent in the sandbox runs arbitrary bash, so whatever the sandbox holds, the
agent can read. The sandbox therefore gets the work item's per-session `secret`
and nothing else. The sessions token inside that secret is scoped to one
session, so a leaked token cannot claim another session's work.

Two consequences:

- **Skills are not downloaded.** The skills API only accepts the environment
  key. The runner logs `failed to download skill` and carries on.
- **A work item with no secret is refused.** Some environments do not issue
  per-session secrets. The webhook force-stops such an item and logs
  `REFUSED`. To run it anyway with the environment key inside the sandbox,
  export `ALLOW_ENVIRONMENT_KEY_IN_SANDBOX=true` on the host. Do that only when
  every session in the environment trusts every other. Setting it also
  restores skill downloads.
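
The rules above can be sketched as one decision about which variables enter
the sandbox. `sandbox_credentials` and `Refused` are hypothetical names.

```python
from collections.abc import Mapping
from typing import Optional


class Refused(Exception):
    """Hypothetical: the caller force-stops the item and logs REFUSED."""


def sandbox_credentials(
    secret: Optional[str], host_env: Mapping[str, str]
) -> dict[str, str]:
    creds: dict[str, str] = {}
    if secret:
        # Scoped to one session, so the agent may read it.
        creds["ANTHROPIC_WORK_SECRET"] = secret
    elif host_env.get("ALLOW_ENVIRONMENT_KEY_IN_SANDBOX") == "true":
        # No secret: the opt-in runs the item with the environment key instead.
        creds["ANTHROPIC_ENVIRONMENT_KEY"] = host_env["ANTHROPIC_ENVIRONMENT_KEY"]
    if not creds:
        raise Refused("no per-session secret and no opt-in")
    return creds


host = {"ANTHROPIC_ENVIRONMENT_KEY": "placeholder-key"}
print(sandbox_credentials("placeholder-secret", host))
# {'ANTHROPIC_WORK_SECRET': 'placeholder-secret'}
```

The result starts empty and only named variables are added, so the rest of the
host environment never reaches the sandbox by accident.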

## How to use it

Needs Python 3.11+, a Daytona API key, the
[`ant` CLI](https://platform.claude.com/docs/en/cli-sdks-libraries/cli/quickstart)
2.0 or later, `jq`, and
`ant auth login` once (or `ANTHROPIC_API_KEY` exported in your shell).

One-time setup, from `managed-agents/self-hosted-sandboxes/webhook-demo/`:

```sh
ant apply .          # creates the self-hosted environment + demo agent, records their IDs in claude-lock.json
jq -r '.resources["./environments/webhook-demo.yaml"].id' claude-lock.json    # the env_... ID the next step needs
# Mint a key for that environment in the Console (Environments -> it -> Keys)
```

[`ant apply`](https://platform.claude.com/docs/en/cli-sdks-libraries/cli/apply)
reads the agent from `agents/webhook-demo.md` and the environment from
`environments/webhook-demo.yaml`, shows the plan, and creates both once you
approve. The five webhook-started providers share that one directory, so run
`ant apply` once, whichever of them you deploy.
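
To read the IDs from a script instead of `jq`, a small sketch follows. The
lockfile shape is inferred from the `jq` filters in this README, so the real
file may carry more fields. `resource_id` and the sample IDs are hypothetical.

```python
import json


def resource_id(lock_text: str, declared_in: str) -> str:
    """Hypothetical: same lookup as jq's .resources[<file>].id."""
    return json.loads(lock_text)["resources"][declared_in]["id"]


# Assumption: a trimmed stand-in for claude-lock.json with made-up IDs.
sample = json.dumps({
    "resources": {
        "./agents/webhook-demo.md": {"id": "placeholder-agent-id"},
        "./environments/webhook-demo.yaml": {"id": "env_placeholder"},
    }
})
print(resource_id(sample, "./environments/webhook-demo.yaml"))  # env_placeholder
```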

Run the orchestrator:

```sh
cd daytona
# standardwebhooks backs client.beta.webhooks.unwrap(). Only this host needs it.
pip install fastapi uvicorn daytona-sdk standardwebhooks 'anthropic>=2.0.0,<3'

export DAYTONA_API_KEY=... DAYTONA_API_URL=...
export ANTHROPIC_ENVIRONMENT_ID=env_... ANTHROPIC_ENVIRONMENT_KEY=sk-ant-oat...
export ANTHROPIC_WEBHOOK_SECRET=placeholder    # until you register the webhook

uvicorn daytona_webhook:app --host 0.0.0.0 --port 8080
```

Host the app anywhere that can serve HTTPS and reach the Daytona API: Fly,
Render, a VM behind a tunnel. Register its URL in the Console (Manage ->
Webhooks) for the event `session.status_run_started`, in the same workspace as
the environment. Export the `whsec_...` secret the Console issues as
`ANTHROPIC_WEBHOOK_SECRET` and restart `uvicorn`.
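
The restart matters because a delivery only verifies against the secret it was
signed with. A sketch of the Standard Webhooks signature, assuming `unwrap()`
follows that scheme since `standardwebhooks` backs it. `sign`, `verify`, and
the sample values are hypothetical, and the timestamp freshness check is left
out, so use `unwrap()` in real code.

```python
import base64
import hashlib
import hmac


def sign(secret: str, msg_id: str, timestamp: int, body: bytes) -> str:
    """Hypothetical: HMAC-SHA256 over '<id>.<timestamp>.<body>'."""
    key = base64.b64decode(secret.removeprefix("whsec_"))
    signed = f"{msg_id}.{timestamp}.".encode() + body
    digest = hmac.new(key, signed, hashlib.sha256).digest()
    return "v1," + base64.b64encode(digest).decode()


def verify(secret: str, msg_id: str, timestamp: int, body: bytes, header: str) -> bool:
    """Hypothetical: accept if any space-separated signature matches."""
    expected = sign(secret, msg_id, timestamp, body).encode()
    # compare_digest avoids leaking the match length through timing.
    return any(hmac.compare_digest(expected, s.encode()) for s in header.split(" "))


# Assumption: made-up secrets, standing in for the issued and the stale one.
issued = "whsec_" + base64.b64encode(b"issued-key").decode()
stale = "whsec_" + base64.b64encode(b"stale-key").decode()

header = sign(issued, "msg-1", 1700000000, b"{}")
print(verify(issued, "msg-1", 1700000000, b"{}", header))  # True
print(verify(stale, "msg-1", 1700000000, b"{}", header))  # False
```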

To test, run this from this directory. The lockfile keys each ID by the file
that declares the resource:

```sh
lock=../webhook-demo/claude-lock.json
agent=$(jq -r '.resources["./agents/webhook-demo.md"].id' "$lock")
environment=$(jq -r '.resources["./environments/webhook-demo.yaml"].id' "$lock")
ant beta:sessions create --agent "$agent" --environment-id "$environment" \
  --initial-event '{type: user.message, content: [{type: text, text: "Which tools do you have? Try each one."}]}'
# uvicorn's output: [webhook] work=... session=... sandbox=... (created)
```

The runner's own log is `/tmp/runner.log` inside the Daytona sandbox.

## How it works

| File | What it does |
|---|---|
| `daytona_webhook.py` | One route, `POST /`. 1 MiB body cap, signature check, then the SDK poller drains the queue. Skips any work item whose environment or ID shape is wrong. A started sandbox labelled with the session ID is reused. |
| `sandbox_runner.py` | Decodes the sessions token from `ANTHROPIC_WORK_SECRET`, builds the client with it, and calls `handle_item()`. |
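
The skip and reuse rules for `daytona_webhook.py` can be sketched without the
Daytona SDK. Everything named here is hypothetical: a plain list stands in for
the Daytona API.

```python
from dataclasses import dataclass


@dataclass
class Sandbox:
    """Hypothetical stand-in for a Daytona sandbox."""
    label: str
    state: str


def acceptable(environment_id: str, id_shape_ok: bool, expected_env: str) -> bool:
    """Skip items from another environment or with a malformed ID."""
    return environment_id == expected_env and id_shape_ok


def get_or_create(sandboxes: list[Sandbox], session_id: str) -> tuple[Sandbox, bool]:
    """Return the session's sandbox and whether it was just created."""
    for sandbox in sandboxes:
        if sandbox.state == "started" and sandbox.label == session_id:
            return sandbox, False
    sandbox = Sandbox(label=session_id, state="started")
    sandboxes.append(sandbox)
    return sandbox, True


fleet: list[Sandbox] = []
print(get_or_create(fleet, "session-a")[1])  # True
print(get_or_create(fleet, "session-a")[1])  # False
```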

`_spawn()` runs `pip install` inside each fresh sandbox, which adds 10 to 15
seconds before the runner starts. For production, bake the SDK into a custom
Daytona image and drop that line. The two commands it runs in the sandbox are
constants: nothing from a webhook or a work item is interpolated into a shell
command.
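
A local sketch of why a constant command is safe, using `subprocess` and `sh`
in place of the Daytona API. The command, the `VALUE` variable, and `run` are
hypothetical; the point is that untrusted data travels in the environment and
never becomes shell source.

```python
import os
import subprocess

# Hypothetical constant command. The quoted expansion is data, not code.
COMMAND = 'printf "%s" "$VALUE"'


def run(untrusted: str) -> str:
    """Hypothetical: pass the value through the environment, not the string."""
    result = subprocess.run(
        ["sh", "-c", COMMAND],
        env={**os.environ, "VALUE": untrusted},
        capture_output=True,
        text=True,
        check=True,
    )
    return result.stdout


print(run("$(echo injected)"))  # $(echo injected)
```

Formatting the same value into the command string would have let `sh` run the
`$(...)` substitution.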

Deliveries are deduplicated on the event ID in this process's memory, with
"handled" and "in flight" tracked separately. A retry that arrives mid-drain
gets a 503, and the retry of a delivery that raised is processed from scratch.
With several workers, a retry may land on one that has not seen the event.
Correctness does not depend on the deduplication, because claiming a work item
is atomic on the server and a session's sandbox is get-or-create.
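
A minimal single-threaded sketch of the two-set scheme. `Deduper` and `deliver`
are hypothetical names, and the `handled` set is left unbounded for brevity.

```python
from collections.abc import Callable


class Deduper:
    """Hypothetical: per-process memory of webhook event IDs."""

    def __init__(self) -> None:
        self.handled: set[str] = set()
        self.in_flight: set[str] = set()

    def deliver(self, event_id: str, drain: Callable[[], None]) -> str:
        if event_id in self.handled:
            return "2xx"  # acknowledge a duplicate without draining
        if event_id in self.in_flight:
            return "503"  # still draining, so the sender should retry later
        self.in_flight.add(event_id)
        try:
            drain()
        finally:
            # Cleared even if drain() raised, so the retry starts from scratch.
            self.in_flight.discard(event_id)
        self.handled.add(event_id)  # reached only when drain() succeeded
        return "2xx"


dedupe = Deduper()
statuses: list[str] = []


def drain_with_retry() -> None:
    # Simulate a retry of the same event arriving mid-drain.
    statuses.append(dedupe.deliver("event-1", lambda: None))


statuses.append(dedupe.deliver("event-1", drain_with_retry))
print(statuses)  # ['503', '2xx']
```

With a single "seen" set marked on arrival, a delivery that raised would look
finished and its retry would be dropped.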

Anyone who can create a session in your workspace with this `environment_id`
gets a sandbox on your Daytona bill. The environment is the unit of trust.
