# Docker demo with memory: one container per session

Run managed-agent sessions on your own hardware with a memory store that
persists across them. The host polls a self-hosted environment with the
`ant` CLI and starts one Docker container per claimed session. The container
downloads the session's memory store to `/mnt/memory/<store-slug>`, serves
the agent's tools, syncs memory edits back while the session runs, and
exits. The server keeps the memories, so containers are disposable.

This is the [`docker/`](../docker/) demo with two changes: the container runs
the Python SDK's `EnvironmentWorker` (which downloads and syncs the memory
store), and the environment key never enters a container.

## How to use it

Needs Docker, `jq`, the [`ant` CLI](https://platform.claude.com/docs/en/cli-sdks-libraries/cli/quickstart)
2.0 or later (`brew install anthropics/tap/ant`), and `ant auth login` once
(or `ANTHROPIC_API_KEY` exported in your shell). No Python on the host: the
SDK lives in the image.

```sh
cd managed-agents/self-hosted-sandboxes/docker-memory
claude "help me set up and run this self-hosted sandbox memory demo"
```

Or by hand. One-time setup, from this directory:

```sh
ant apply .         # creates the memory store, self-hosted environment, and agent; records their IDs in claude-lock.json
cp .env.example .env
# Mint a key for that environment in the Console (Environments -> your environment -> Keys)
# and set ANTHROPIC_ENVIRONMENT_KEY= in .env
```

[`ant apply`](https://platform.claude.com/docs/en/cli-sdks-libraries/cli/apply)
reads one file per resource: the agent from `agents/memory-demo.md` (its
frontmatter is the configuration and its prose is the system prompt), the
environment from `environments/self-hosted.yaml`, and the store from
`memory_stores/user-preferences.yaml`. It shows the plan and creates all
three once you approve. To change the agent later, edit its file and run
`ant apply` again: it publishes a new version of the same agent, because
`claude-lock.json` remembers which resources these files became. This
repository ignores that file, since every reader creates their own
resources. In a project of your own, commit it.
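
To check that a second apply updated the existing resources instead of
creating new ones, compare the lockfile's IDs before and after. A minimal
sketch, assuming the `.resources[<file>].id` layout this README reads with
`jq` and that a new agent version keeps the same ID. The helper names
`lock_ids` and `reapply_keeps_ids` are hypothetical.

```sh
# Hypothetical helper: print "<resource file> <id>" per lockfile entry, sorted by file.
# Assumes the .resources[<file>].id layout.
lock_ids() {
  jq -r '.resources | to_entries | sort_by(.key) | .[] | "\(.key) \(.value.id)"' claude-lock.json
}

# Hypothetical helper: re-apply, then succeed only if every ID is unchanged.
# Assumes a new agent version keeps the agent's ID.
reapply_keeps_ids() {
  before=$(lock_ids) || return 1
  ant apply . || return 1
  [ "$before" = "$(lock_ids)" ]
}
```

Edit `agents/memory-demo.md`, then run `reapply_keeps_ids && echo "same resources"`.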

Sandbox side, leave running:

```sh
./start.sh          # builds the image, then polls the environment for sessions
```

Control plane, from any other terminal or machine with the same
`claude-lock.json`. Read the three IDs out of the lockfile by the file that
declares each resource, then create a session on the environment with the
store attached and a first message:

```sh
agent=$(jq -r '.resources["./agents/memory-demo.md"].id' claude-lock.json)
environment=$(jq -r '.resources["./environments/self-hosted.yaml"].id' claude-lock.json)
store=$(jq -r '.resources["./memory_stores/user-preferences.yaml"].id' claude-lock.json)
ant beta:sessions create --agent "$agent" --environment-id "$environment" \
  --resource "{type: memory_store, memory_store_id: $store, access: read_write}" \
  --initial-event "{type: user.message, content: [{type: text, text: 'Remember that I indent with tabs, 3 wide.'}]}"
```

`start.sh` logs `[on-work] session=sesn_... (starting)` followed by the
container's own log: `downloaded N memories ... -> /mnt/memory/user-preferences`,
the tool calls, and `session idle after end_turn for 60s; stopping` before
the container exits. To prove the memory outlived the container, run the same
`create` command with `text: 'What do you know about my preferences?'`. A
fresh container downloads the store and the agent answers from it. To see
what the server holds:

```sh
ant beta:memory-stores:memories list --memory-store-id "$store" --view full
```
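
If you repeat this round trip often, a wrapper saves retyping the `create`
command. A minimal sketch, assuming `$agent`, `$environment`, and `$store`
are set from the lockfile and that the flag values parse as YAML, where a
single quote inside `'...'` is escaped by doubling it. The name `ask` is
hypothetical.

```sh
# Hypothetical helper: start a new session whose first message is $1.
ask() {
  # Assumes YAML single-quoted scalars: double any embedded single quote.
  text=$(printf '%s' "$1" | sed "s/'/''/g")
  ant beta:sessions create --agent "$agent" --environment-id "$environment" \
    --resource "{type: memory_store, memory_store_id: $store, access: read_write}" \
    --initial-event "{type: user.message, content: [{type: text, text: '$text'}]}"
}
```

Run `ask "Remember that I indent with tabs, 3 wide."`, wait for that
container to exit, then run `ask "What do you know about my preferences?"`.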

`access: read_only` attaches the store for sessions that may read but never
write (the file tools refuse writes under that mount). A different
`memory_store_id` is a blank slate the first store's sessions never see:
one store per end user is the pattern.
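
One way to apply that pattern is to build the `--resource` value from a
user-to-store mapping. A minimal sketch: the file `stores.txt` (one
`<user> <memory_store_id>` pair per line) and the helper `memory_resource`
are hypothetical and not part of this demo.

```sh
# Hypothetical helper: print the --resource value for user $1 with access $2.
# Assumes a hypothetical stores.txt holding "<user> <memory_store_id>" lines.
memory_resource() {
  user=$1
  access=${2:-read_only}   # default to the mode that cannot write
  case $access in
    read_only|read_write) ;;
    *) echo "unknown access mode: $access" >&2; return 2 ;;
  esac
  id=$(awk -v u="$user" '$1 == u { print $2; exit }' stores.txt)
  # Fail for an unknown user instead of falling back to a shared store.
  [ -n "$id" ] || { echo "no store for user: $user" >&2; return 1; }
  printf '{type: memory_store, memory_store_id: %s, access: %s}\n' "$id" "$access"
}
```

Capture the value first, as in `res=$(memory_resource alice read_write) && ...`,
and pass `--resource "$res"`, so a failed lookup never creates a session.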

One poller serves one session at a time: the CLI stops a work item as soon
as its `--on-work` script returns, so `on-work.sh` stays attached to the
container until it exits. Run `./start.sh` in as many terminals or on as
many hosts as you want concurrent sessions. The environment is a queue and
spreads sessions across them.
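
Several pollers can also share one terminal. A minimal sketch. The name `run_pollers` and the `poller-N.log` files are
hypothetical.

```sh
# Hypothetical helper: run $1 pollers (default 2), one log file each.
# The body is a subshell so the trap does not leak into your shell.
run_pollers() (
  n=${1:-2}
  i=1
  pids=
  # $pids expands when the signal arrives.
  trap 'kill $pids 2>/dev/null' INT TERM
  while [ "$i" -le "$n" ]; do
    ./start.sh >"poller-$i.log" 2>&1 &
    pids="$pids $!"
    i=$((i + 1))
  done
  wait   # block until the pollers exit or a trapped signal arrives
)
```

`run_pollers 3` serves up to three sessions at once. Follow them with
`tail -f poller-*.log`.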

## How it works

| File | Role |
|---|---|
| `agents/memory-demo.md`, `environments/self-hosted.yaml`, `memory_stores/user-preferences.yaml` | The agent, self-hosted environment, and memory store, as files for `ant apply`. The agent pins `tools: [{type: agent_toolset_20260401}]`, the toolset `worker.py` serves. Without the pin, the server-default toolset includes tools the worker does not own, so the session stalls (`tool 'repl' not owned by this runner`). |
| `start.sh` | Host. Builds the image, execs `ant beta:worker poll --on-work on-work.sh` with the environment ID from `claude-lock.json` and the environment key from `.env`. |
| `on-work.sh` | Host, once per claimed work item. Reads the item's per-session `secret` off stdin and runs an attached `--rm` container with only that secret, returning when it exits. Refuses items that carry no secret. `SANDBOX_DOCKER_RUN_ARGS` adds `docker run` flags. |
| `Dockerfile`, `worker.py` | Container. `python:3.12-slim` + the `anthropic` SDK (1.9.0 or later) + `rg`/`git`/`curl`/`jq`. `worker.py` pulls the sessions token out of the secret and calls `EnvironmentWorker.handle_item()`: memory download and sync, tool dispatch, lease heartbeat, force-stop on exit. |
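
The core of the `on-work.sh` step can be sketched in a few lines of POSIX
shell. This is not the script itself: the function `run_work_item` and the
image name `memory-demo-worker` are this sketch's own names. The SDK's
`handle_item()` reads the per-session secret from `ANTHROPIC_WORK_SECRET`
and the session, work, and environment IDs from the `ANTHROPIC_*` variables.

```sh
# Hypothetical sketch: run one work item. $1 = session ID, $2 = per-session secret.
run_work_item() {
  session_id=$1
  secret=$2
  if [ -z "$secret" ]; then
    echo "refusing work item with no secret" >&2
    return 1
  fi
  # No -d flag, so this call returns only when the container exits.
  # "-e NAME" with no value copies it from this process's environment,
  # which keeps the secret off the docker command line.
  # memory-demo-worker is a placeholder image name.
  # SANDBOX_DOCKER_RUN_ARGS is unquoted on purpose so it splits into flags.
  ANTHROPIC_WORK_SECRET=$secret docker run --rm -e ANTHROPIC_WORK_SECRET \
    -e ANTHROPIC_SESSION_ID -e ANTHROPIC_WORK_ID -e ANTHROPIC_ENVIRONMENT_ID \
    -e ANTHROPIC_BASE_URL \
    -v "shs-mem-ws-$session_id:/workspace" \
    ${SANDBOX_DOCKER_RUN_ARGS:-} memory-demo-worker
}
```

The work item arrives on stdin as JSON with a top-level `secret` field, so
`jq -r '.secret // empty'` yields the second argument,
and a missing field becomes the empty string that gets refused.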

Three credentials, three blast radii. Your org credential (`ant auth login`
or `ANTHROPIC_API_KEY`) runs `ant apply` and creates sessions, and never
reaches the sandbox host. The environment key lives only in the `start.sh`
poller and can only claim work. Each container holds only its session's
token, so an agent that reads its own environment (it runs arbitrary bash)
cannot claim other sessions' work or read their memories. The memory
endpoints reject the environment key outright. The trade-off: the skills
API accepts the environment key but not the session token, so an agent with
skills runs without them here (the worker logs the failed download and carries
on). If you need skills, pass the key in as `docker/` does and accept its
weaker isolation, or bake the skill files into the image.
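
You can spot-check the isolation claim against a running container (find its
ID with `docker ps`). A minimal sketch with a hypothetical helper name,
`check_env_key`. It looks only for the variable name
`ANTHROPIC_ENVIRONMENT_KEY` in the container's configured environment, so it
would miss a key passed under another name or in a file.

```sh
# Hypothetical helper: report whether container $1 was started with the environment key.
check_env_key() {
  # Capture first, so a wrong container ID fails instead of reporting "clean".
  vars=$(docker inspect --format '{{range .Config.Env}}{{println .}}{{end}}' "$1") || return 2
  if printf '%s\n' "$vars" | grep -q '^ANTHROPIC_ENVIRONMENT_KEY='; then
    echo "environment key present"
    return 1
  fi
  echo "clean"
}
```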

One container per session is what keeps memories apart. A store mounts at
a fixed path derived from its name (`/mnt/memory/user-preferences`), and
the agent addresses that exact path, so two sessions on one filesystem
would read and overwrite each other's directory. A fresh container gives
each session its own mount, clean even after a crash. Only `/workspace`
persists, on a per-session volume (`shs-mem-ws-<session_id>`) that is never
removed automatically: run `docker volume rm` on the volumes of dead sessions.
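
A minimal cleanup sketch, with hypothetical helper names. Listing and
removing are separate steps because an unused volume only means that no
container references it right now, which may also be true of a session you
plan to continue.

```sh
# Hypothetical helper: list workspace volumes that no container references.
unused_ws_volumes() {
  docker volume ls -q --filter name=shs-mem-ws- --filter dangling=true
}

# Hypothetical helper: remove the workspace volume of each session ID given,
# stopping at the first failure (docker refuses to remove a volume in use).
rm_ws_volumes() {
  for sid in "$@"; do
    docker volume rm "shs-mem-ws-$sid" || return 1
  done
}
```

Review the output of `unused_ws_volumes`, then pass only the IDs of finished
sessions to `rm_ws_volumes`.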

## How sync behaves

The SDK downloads the store before the session's tools run. It then
reconciles the directory with the server every 15s (checked after each tool
call, tunable via `memory_sync_interval` on `EnvironmentWorker`) and once
more at a clean end. A session that dies mid-run gets a bounded push-only
flush instead. The directory is removed on teardown.

Reconciliation is per file: local-only changes upload, remote-only changes
download, and a same-file conflict takes the server version with a warning.
Uploads carry a `content_sha256` precondition, so two sessions sharing a
store merge cleanly when they write different files, and a lost race on the
same file drops the loser's push instead of corrupting the file. A local
delete propagates only after the file has stayed gone for 30s and a re-check
confirms it, so a wiped directory re-downloads instead of emptying the store.

The `.anthropic-memory-store` marker in each mount is how the SDK decides to
trust the folder. The marker never syncs, and agents can ignore it.
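
The per-file rules can be modeled as a three-way comparison of content
hashes. This is a sketch of the behavior described here, not the SDK's code:
tracking a last-synced hash, using `-` for an absent file, and the action
names are assumptions. The marker check and the wiped-directory case are
left out.

```sh
# Hypothetical model: choose the sync action for one file.
# $1 = hash at last sync (assumed baseline), $2 = local hash, $3 = server hash,
# $4 = seconds the local file has been missing. "-" means the file is absent.
reconcile_action() {
  base=$1
  mine=$2
  server=$3
  gone=${4:-0}
  if [ "$mine" = "$server" ]; then
    echo in-sync
  elif [ "$mine" = "$base" ]; then
    echo download               # only the server changed
  elif [ "$server" != "$base" ]; then
    echo take-server-and-warn   # both sides changed: conflict
  elif [ "$mine" != - ]; then
    echo upload                 # only local changed; sent with the content_sha256 precondition
  elif [ "$gone" -ge 30 ]; then
    echo recheck-then-delete    # local delete has lasted 30s
  else
    echo wait                   # local delete is too recent to trust
  fi
}

reconcile_action aaa bbb aaa    # prints "upload"
reconcile_action aaa bbb ccc    # prints "take-server-and-warn"
reconcile_action aaa - aaa 10   # prints "wait"
```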
