# Docker demo: one container per session

Run managed-agent sessions on hardware you control. The host runs
`ant beta:worker poll` against a self-hosted environment, and for each
claimed session its `--on-work` script runs a short-lived Docker container
whose entrypoint is `ant beta:worker run`. That container downloads the
agent's skills, serves the session's tools (`bash`, `read`, `write`, `edit`,
`glob`, `grep`), heartbeats the work-item lease, and exits 60s after the
session idles. Nothing is exposed to the internet: the poller only makes
outbound long-poll requests to the API.

## How to use it

Needs Docker, `jq`, the [`ant` CLI](https://platform.claude.com/docs/en/cli-sdks-libraries/cli/quickstart)
2.0 or later (`brew install anthropics/tap/ant`), and `ant auth login` once
(or `ANTHROPIC_API_KEY` exported in your shell).
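
A quick preflight can catch a missing tool before setup. This is a minimal
sketch: `check_tools` is a hypothetical helper, not part of the demo, and it
only checks that each command is on `PATH`, not the `ant` version or your
login.

```sh
# Hypothetical helper: report every missing command, not just the first one.
check_tools() {
  missing=0
  for tool in "$@"; do
    if ! command -v "$tool" >/dev/null 2>&1; then
      echo "missing: $tool" >&2
      missing=1
    fi
  done
  return "$missing"
}

check_tools docker jq ant || echo "install the missing tools first" >&2
```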

```sh
cd managed-agents/self-hosted-sandboxes/docker
claude "help me set up and run this self-hosted sandbox demo"
```

Or do it by hand. One-time setup, from this directory:

```sh
ant apply .          # creates the self-hosted environment + agent, records their IDs in claude-lock.json
cp .env.example .env
# Mint a key for that environment in the Console (Environments -> your environment -> Keys)
# and set ANTHROPIC_ENVIRONMENT_KEY= in .env
```

[`ant apply`](https://platform.claude.com/docs/en/cli-sdks-libraries/cli/apply)
reads the agent from `agents/sandbox-demo.md`, whose frontmatter is the
configuration and whose prose is the system prompt, and the environment from
`environments/self-hosted.yaml`. It shows the plan and creates both once you
approve. To change the agent later, edit its file and run `ant apply` again:
it publishes a new version of the same agent, because `claude-lock.json`
records which resource each file created. This repository git-ignores that
file, since every reader creates their own resources. In a project of your
own, commit it.
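
One way to confirm that a re-apply updated the existing agent is to compare
its ID in the lockfile before and after. A minimal sketch, assuming you run
it from this directory; `reapply` is a hypothetical helper name.

```sh
# Hypothetical helper: re-run `ant apply .` and check the agent ID is unchanged.
reapply() {
  query='.resources["./agents/sandbox-demo.md"].id'
  before=$(jq -r "$query" claude-lock.json) || return 1
  ant apply . || return 1   # output is not captured, so the plan stays visible
  after=$(jq -r "$query" claude-lock.json) || return 1
  if [ "$before" = "$after" ]; then
    echo "same agent: $after"
  else
    echo "agent ID changed: $before -> $after" >&2
    return 1
  fi
}
```

Edit `agents/sandbox-demo.md`, then run `reapply`.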

On the sandbox side, start the poller and leave it running:

```sh
./start.sh           # builds the image, then polls the environment for sessions
```

On the control-plane side, create a session from any other terminal or
machine with the same `claude-lock.json`. The lockfile keys each resource's
ID by the path of the file that declares it:

```sh
agent=$(jq -r '.resources["./agents/sandbox-demo.md"].id' claude-lock.json)
environment=$(jq -r '.resources["./environments/self-hosted.yaml"].id' claude-lock.json)
ant beta:sessions create --agent "$agent" --environment-id "$environment" \
  --initial-event '{type: user.message, content: [{type: text, text: "Which tools do you have? Try each one."}]}'
```
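
`jq -r` prints the string `null` when a key is absent, so a mistyped path
would be passed to `ant` as an ID. A minimal sketch of a stricter lookup,
assuming the same `.resources[<path>].id` layout; `lock_id` is a
hypothetical helper name.

```sh
# Hypothetical helper: print the ID recorded for a declaring file.
# $1 = path as written in the lockfile, $2 = lockfile (optional).
lock_id() {
  # `// empty` suppresses a null ID, and -e then exits non-zero
  # because no result was produced.
  jq -er --arg file "$1" '.resources[$file].id // empty' "${2:-claude-lock.json}"
}
```

For example, `agent=$(lock_id ./agents/sandbox-demo.md) || echo "run ant apply first" >&2`.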

`start.sh` logs `[on-work] session=sesn_... (starting)` followed by the
container's own log (`downloaded skill ...`, `executing tool ...`) until it
prints `session idle after end_turn; stopping` and the container exits.
Send the session another message (`ant beta:sessions:events send`) and a
new container picks it up with the same `/workspace`, which lives on a
per-session volume (`shs-ws-<session_id>`). The volume outlives the
container, so remove it with `docker volume rm` once its session is dead.
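
Volume cleanup might look like this minimal sketch. Both function names are
hypothetical, and it assumes you decide for yourself which sessions are
finished.

```sh
# Hypothetical helper: print the session ID behind each workspace volume.
# The name filter matches substrings, so sed keeps only the exact prefix.
list_session_volumes() {
  docker volume ls -q --filter name=shs-ws- | sed -n 's/^shs-ws-//p'
}

# Hypothetical helper: delete the workspace volume of each given session ID,
# stopping at the first failure.
rm_session_volumes() {
  for session_id in "$@"; do
    docker volume rm "shs-ws-${session_id}" || return 1
  done
}
```

Removal takes explicit IDs on purpose. An idle session has no container, so
Docker reports its volume as dangling even though the next message would
reuse it, and deleting every dangling volume would wipe those workspaces too.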

One poller serves one session at a time: the CLI stops a work item as soon
as its `--on-work` script returns, so `on-work.sh` stays attached to the
container until it exits. Run one `./start.sh` per concurrent session you
want, in separate terminals or on separate hosts. The environment acts as a
queue and spreads sessions across the pollers.
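
Several pollers can also share one terminal. A minimal sketch for POSIX `sh`
or bash, run from this directory; `run_pollers` and the `poller-N.log` names
are hypothetical.

```sh
# Hypothetical helper: start $1 pollers, each logging to its own file.
# The body is a subshell, so the trap does not leak into your shell.
run_pollers() (
  pids=""
  # On Ctrl-C or SIGTERM, send SIGTERM to every poller started so far.
  # $pids is unquoted so it splits into one argument per PID.
  trap 'kill $pids 2>/dev/null; exit 130' INT TERM
  i=1
  while [ "$i" -le "$1" ]; do
    ./start.sh >"poller-$i.log" 2>&1 &
    pids="$pids $!"
    i=$((i + 1))
  done
  wait   # block until every poller exits
)
```

`run_pollers 3` allows up to three concurrent sessions on this host. Because
`start.sh` execs `ant`, each recorded PID is the poller itself once the image
build finishes.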

## How it works

| File | Role |
|---|---|
| `agents/sandbox-demo.md`, `environments/self-hosted.yaml` | The agent and the self-hosted environment, as files for `ant apply`. The agent pins `tools: [{type: agent_toolset_20260401}]`, the toolset `ant beta:worker run` serves. A server-default toolset includes tools the worker does not serve, and the session stalls when the agent calls one. |
| `start.sh` | Builds the image, execs `ant beta:worker poll --on-work on-work.sh` with the environment ID from `claude-lock.json` and the environment key from `.env`. |
| `on-work.sh` | Once per claimed work item: runs an attached `--rm` per-session container and returns when it exits. `SANDBOX_DOCKER_RUN_ARGS` adds `docker run` flags (resource limits, networks). |
| `Dockerfile` | `debian:12-slim` + `ant` (pinned by `ARG ANT_VERSION`, fetched for the image's architecture) + `rg`/`git`/`curl`/`jq`, `ENTRYPOINT ant beta:worker run`. Add whatever else your agents need. |
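
The `on-work.sh` row roughly corresponds to the minimal sketch here, which is
not the script itself. The function name `run_session` and the image tag
`your-image` are placeholders, and whatever tells `ant beta:worker run` which
work item to serve is left out.

```sh
# Hypothetical sketch of one work item: $1 is the session ID.
run_session() {
  session_id=$1
  echo "[on-work] session=${session_id} (starting)"
  # No -d: docker stays attached and its exit status becomes ours.
  # `-e NAME` with no value copies the exported variable, which keeps the
  # key off the command line.
  # SANDBOX_DOCKER_RUN_ARGS is unquoted here to split into flags.
  # your-image stands for the image that start.sh builds.
  docker run --rm \
    -v "shs-ws-${session_id}:/workspace" \
    -e ANTHROPIC_ENVIRONMENT_KEY \
    ${SANDBOX_DOCKER_RUN_ARGS:-} \
    your-image
}
```

Limits can be set at launch:
`SANDBOX_DOCKER_RUN_ARGS='--memory 2g --cpus 2 --pids-limit 256' ./start.sh`.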

One credential everywhere: the environment key. The poller claims work with
it and `on-work.sh` passes it into each container, where
`ant beta:worker run` uses it for the session's event stream, the lease
heartbeat, and the skills download. An agent runs arbitrary bash, so it can
read its container's environment and with it the key every session shares.
Here the containers limit the blast radius for the host but do not isolate
sessions from each other. The [`docker-memory/`](../docker-memory/)
variant shows the per-session token split that isolates sessions from each
other, and what it costs.
