# Modal: one Sandbox per session, started by a webhook

Run managed-agent sessions in [Modal](https://modal.com) Sandboxes. Two files:

- `modal_sandbox_webhook.py` is a Modal app. It receives Anthropic's
  `session.status_run_started` webhook, verifies it with
  `client.beta.webhooks.unwrap()`, drains the self-hosted environment's work
  queue with `client.beta.environments.work.poller(drain=True, auto_stop=False)`,
  and starts a Modal Sandbox per claimed session. A per-session `modal.Volume`
  is mounted at `/workspace`, so the agent's working tree and any downloaded
  skills survive Sandbox restarts for the same session.
- `sandbox_runner.py` runs inside that Sandbox and calls
  `client.beta.environments.work.worker(...).handle_item()`. That call builds
  the per-session tool context, tries to download the agent's skills into
  `/workspace/skills/<name>/` (this needs the environment key, see
  [Where the key lives](#where-the-key-lives)), runs a `SessionToolRunner`
  (heartbeat, reconcile, event stream,
  `bash`/`read`/`write`/`edit`/`glob`/`grep` dispatch, result posting), and
  force-stops the work item on exit. [`../daytona/`](../daytona/) uses an
  identical copy.

The webhook is only a wake-up signal. Each delivery drains everything that is
queued, so one delivery also picks up the work from any that were missed.
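A minimal in-memory sketch of that drain behavior, not the webhook's actual
code. The `drain` helper, the `(work_id, session_id)` tuples, and the sandbox
names are hypothetical stand-ins for the SDK poller and Modal Sandboxes:

```python
from collections import deque


def drain(queue: deque, sandboxes: dict) -> list:
    """Hypothetical helper: claim every queued item, one sandbox per session."""
    log = []
    while queue:  # keep claiming until the queue is empty
        work_id, session_id = queue.popleft()
        status = "reused" if session_id in sandboxes else "created"
        # The string stands in for a real Modal Sandbox handle.
        sandboxes.setdefault(session_id, f"sandbox-for-{session_id}")
        log.append((work_id, session_id, status))
    return log


# Three items were queued, but only one webhook arrived.
queue = deque([("w1", "s1"), ("w2", "s2"), ("w3", "s1")])
sandboxes = {}
log = drain(queue, sandboxes)
print(log)  # [('w1', 's1', 'created'), ('w2', 's2', 'created'), ('w3', 's1', 'reused')]
```

The loop never looks at which event triggered it, which is why a lost delivery
only delays work until the next one arrives.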

## Where the key lives

The environment key stays in the webhook function. The agent in the Sandbox
runs arbitrary bash, so it can read whatever the Sandbox holds. The Sandbox
therefore gets the work item's per-session `secret` and nothing else. The
sessions token inside that secret is scoped to one session, so a leaked token
cannot claim another session's work.

Two consequences:

- **Skills are not downloaded.** The skills API only accepts the environment
  key. The runner logs `failed to download skill` and carries on.
- **A work item with no secret is refused.** Some environments do not issue
  per-session secrets. The webhook force-stops such an item and logs
  `REFUSED`. To run it anyway with the environment key inside the Sandbox, add
  `ALLOW_ENVIRONMENT_KEY_IN_SANDBOX=true` to the Modal secret. Do that only
  when every session in the environment trusts every other. The flag also
  restores skill downloads.
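The credential choice can be sketched as below. `sandbox_credential` and
`Refused` are hypothetical names; check `modal_sandbox_webhook.py` for the real
rules.

```python
from typing import Mapping, Optional


class Refused(Exception):
    """Hypothetical: the work item has no secret and no fallback is allowed."""


def sandbox_credential(secret: Optional[str], env: Mapping[str, str]) -> str:
    """Return the one credential to place in the Sandbox."""
    if secret:
        return secret
    if env.get("ALLOW_ENVIRONMENT_KEY_IN_SANDBOX") == "true":
        return env["ANTHROPIC_ENVIRONMENT_KEY"]
    raise Refused("work item has no per-session secret")


webhook_env = {"ANTHROPIC_ENVIRONMENT_KEY": "example-key"}
print(sandbox_credential("example-secret", webhook_env))
# example-secret
```

Raising by default keeps the failure closed: the environment key leaves the
webhook function only on an explicit opt-in.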

## How to use it

Needs:

- Python 3.12
- `pip install modal` and `modal setup`
- the [`ant` CLI](https://platform.claude.com/docs/en/cli-sdks-libraries/cli/quickstart)
  2.0 or later
- `jq`
- `ant auth login` once (or `ANTHROPIC_API_KEY` exported in your shell)

One-time setup, from `managed-agents/self-hosted-sandboxes/webhook-demo/`:

```sh
ant apply .          # creates the self-hosted environment + demo agent, records their IDs in claude-lock.json
jq -r '.resources["./environments/webhook-demo.yaml"].id' claude-lock.json    # the env_... ID the next step needs
# Mint a key for that environment in the Console (Environments -> it -> Keys)
```

[`ant apply`](https://platform.claude.com/docs/en/cli-sdks-libraries/cli/apply)
reads the agent from `agents/webhook-demo.md` and the environment from
`environments/webhook-demo.yaml`, shows the plan, and creates both once you
approve. The five webhook-started providers share that one directory, so run
it once, no matter which of them you deploy.

Deploy:

```sh
cd modal
modal secret create self-hosted-sandboxes-secrets \
    ANTHROPIC_WEBHOOK_SECRET=placeholder \
    ANTHROPIC_ENVIRONMENT_ID='env_...' \
    ANTHROPIC_ENVIRONMENT_KEY='sk-ant-oat...'
modal deploy modal_sandbox_webhook.py    # prints a *.modal.run URL
```

Register that URL in the Console (Manage -> Webhooks) for the event
`session.status_run_started`, in the same workspace as the environment. Copy
the `whsec_...` secret it issues, then re-create the Modal secret with it:

```sh
modal secret create self-hosted-sandboxes-secrets \
    ANTHROPIC_WEBHOOK_SECRET='whsec_...' \
    ANTHROPIC_ENVIRONMENT_ID='env_...' \
    ANTHROPIC_ENVIRONMENT_KEY='sk-ant-oat...' \
    --force
```

No redeploy is needed: secrets are read when a container starts. A container
that is already running keeps the old values until it is replaced.
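It is easy to leave `placeholder` in the secret after the first deploy. A rough
check, assuming the prefixes shown in the commands above are stable;
`misconfigured` is a hypothetical helper, not part of this example's files:

```python
# Assumption: these prefixes, copied from the commands above, do not change.
EXPECTED_PREFIXES = {
    "ANTHROPIC_WEBHOOK_SECRET": "whsec_",
    "ANTHROPIC_ENVIRONMENT_ID": "env_",
    "ANTHROPIC_ENVIRONMENT_KEY": "sk-ant-oat",
}


def misconfigured(env: dict) -> list:
    """Hypothetical helper: names that are missing or have the wrong prefix."""
    return [
        name
        for name, prefix in EXPECTED_PREFIXES.items()
        if not env.get(name, "").startswith(prefix)
    ]


# Made-up values in the state left by the first deploy.
first_deploy = {
    "ANTHROPIC_WEBHOOK_SECRET": "placeholder",
    "ANTHROPIC_ENVIRONMENT_ID": "env_example",
    "ANTHROPIC_ENVIRONMENT_KEY": "sk-ant-oat-example",
}
print(misconfigured(first_deploy))  # ['ANTHROPIC_WEBHOOK_SECRET']
```

It checks shape only, so a well-formed but wrong value still passes.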

Test, from this directory. The lockfile keys each ID by the path of the file
that declares the resource:

```sh
lock=../webhook-demo/claude-lock.json
agent=$(jq -r '.resources["./agents/webhook-demo.md"].id' "$lock")
environment=$(jq -r '.resources["./environments/webhook-demo.yaml"].id' "$lock")
ant beta:sessions create --agent "$agent" --environment-id "$environment" \
  --initial-event '{type: user.message, content: [{type: text, text: "Which tools do you have? Try each one."}]}'
modal app logs self-hosted-sandboxes
# [webhook] event=session.status_run_started session_id=...
# [webhook] work=... session=... sandbox=sb-... (created)
```

The Sandbox's own output (the `[runner]` lines, starting with
`credential=per-session token`) shows in the Modal dashboard under
Apps -> self-hosted-sandboxes -> Sandboxes.
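To script the test step, the `jq` lookups translate roughly as below. The
lockfile shape is inferred from those `jq` paths alone, and `resource_id` and
the sample IDs are hypothetical:

```python
import json


def resource_id(lock_text: str, declared_in: str) -> str:
    """Hypothetical helper, equivalent to jq's .resources[declared_in].id"""
    return json.loads(lock_text)["resources"][declared_in]["id"]


# Made-up IDs. Assumption: a real claude-lock.json may hold more fields.
sample = json.dumps({
    "resources": {
        "./agents/webhook-demo.md": {"id": "example-agent-id"},
        "./environments/webhook-demo.yaml": {"id": "env_example"},
    }
})
agent = resource_id(sample, "./agents/webhook-demo.md")
environment = resource_id(sample, "./environments/webhook-demo.yaml")
print(agent, environment)  # example-agent-id env_example
```

For a real run, pass the text of `../webhook-demo/claude-lock.json` instead of
`sample`. A missing resource raises `KeyError` here, where `jq -r` would print
`null`.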

Editing either Python file needs a redeploy. Editing only the secret does not.
For a clean slate while iterating, `modal app stop self-hosted-sandboxes`
before you redeploy.

## Using the worker as a library

`client.beta.environments.work.worker(...)` composes the whole loop: poll, set
up the workdir and download the session agent's skills, run the tools while
heartbeating the work-item lease, force-stop on exit, loop. `.run()` is the
long-lived form, for your own poller process:

```python
import asyncio, os
from anthropic import AsyncAnthropic

environment_key = os.environ["ANTHROPIC_ENVIRONMENT_KEY"]

async def main() -> None:
    async with AsyncAnthropic(auth_token=environment_key) as client:
        await client.beta.environments.work.worker(
            environment_id=os.environ["ANTHROPIC_ENVIRONMENT_ID"],
            environment_key=environment_key,
            workdir="/workspace",
        ).run()

asyncio.run(main())
```

`.handle_item()` is the per-item form `sandbox_runner.py` uses. It reads the
`ANTHROPIC_*` env vars and services the one work item something else already
claimed.
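Both forms service an item the same way: heartbeat the lease while the tools
run, then force-stop on exit. A minimal `asyncio` sketch of that shape, not the
SDK's implementation; `service_item`, its three callbacks, and the interval are
hypothetical:

```python
import asyncio


async def service_item(run_tools, heartbeat, force_stop, interval: float) -> None:
    """Hypothetical: run the tools under a lease, force-stop however they end."""

    async def keep_lease() -> None:
        while True:
            await heartbeat()
            await asyncio.sleep(interval)

    lease = asyncio.create_task(keep_lease())
    try:
        await run_tools()
    finally:
        lease.cancel()
        # Wait for the heartbeat task to end, swallowing its cancellation.
        await asyncio.gather(lease, return_exceptions=True)
        await force_stop()


async def demo() -> list:
    events = []

    async def run_tools() -> None:
        await asyncio.sleep(0.05)
        raise RuntimeError("tool crashed")

    async def heartbeat() -> None:
        events.append("heartbeat")

    async def force_stop() -> None:
        events.append("force-stop")

    try:
        await service_item(run_tools, heartbeat, force_stop, interval=0.01)
    except RuntimeError:
        events.append("error surfaced")
    return events


events = asyncio.run(demo())
print(events[-2:])  # ['force-stop', 'error surfaced']
```

Putting the stop in `finally` releases the work item even when a tool raises.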

`worker(...)` accepts the same tool type as `client.beta.messages.tool_runner`,
so you can filter or extend the defaults. `tools` is a factory called once per
claimed session with that session's tool context:

```python
from anthropic.lib.tools import beta_async_tool
from anthropic.lib.tools.agent_toolset import AgentToolContext, beta_agent_toolset_20260401

@beta_async_tool
async def fetch_url(url: str) -> str: ...

def tools(env: AgentToolContext):
    # drop grep, add a custom tool
    return [t for t in beta_agent_toolset_20260401(env) if t.name != "grep"] + [fetch_url]

client.beta.environments.work.worker(..., tools=tools)
```

## How it works

| File | What it does |
|---|---|
| `modal_sandbox_webhook.py` | POST only, 1 MiB body cap, signature check, then the SDK poller drains the queue. Skips any work item whose environment or ID shape is wrong. A live Sandbox for the session is reused. |
| `sandbox_runner.py` | Decodes the sessions token from `ANTHROPIC_WORK_SECRET`, builds the client with it, and calls `handle_item()`. |

Both images pin `anthropic>=2.0.0,<3`.
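The webhook's request checks from the table can be sketched as one filter.
`verify` is a hypothetical stand-in for `client.beta.webhooks.unwrap()`:

```python
from typing import Callable

MAX_BODY_BYTES = 1024 * 1024  # 1 MiB


def gate(method: str, body: bytes, verify: Callable[[bytes], bool]) -> bool:
    """Hypothetical request filter, cheapest check first."""
    if method != "POST":
        return False
    if len(body) > MAX_BODY_BYTES:
        return False
    if not verify(body):
        return False
    return True  # safe to drain the queue


print(gate("GET", b"", lambda body: True))  # False
```

Checking method and size first means an oversized request never reaches the
signature check.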

Idle policy is the SDK default: the runner exits 60s after
`session.status_idle` with `stop_reason: end_turn`, and any other event resets
the clock. The Sandbox has a one-hour hard timeout.

Deliveries are deduplicated on the event ID in the container's memory, with
"handled" and "in flight" tracked separately. That is best effort: Modal may
serve a retry from another container. Nothing depends on it, because claiming
a work item is atomic on the server and a session's Sandbox is get-or-create.
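One plausible shape for that two-set bookkeeping, as a sketch rather than the
webhook's code. `Deduper` and its return values are hypothetical, and it
assumes a failed delivery should stay retryable:

```python
from typing import Callable


class Deduper:
    """Hypothetical per-container dedup on the event ID."""

    def __init__(self) -> None:
        self.handled = set()
        self.in_flight = set()

    def deliver(self, event_id: str, handle: Callable[[], None]) -> str:
        if event_id in self.handled:
            return "duplicate"
        if event_id in self.in_flight:
            return "busy"
        self.in_flight.add(event_id)
        try:
            handle()
        finally:
            self.in_flight.discard(event_id)
        # Assumption: only a successful delivery counts as handled.
        self.handled.add(event_id)
        return "handled"


def fail() -> None:
    raise RuntimeError("drain failed")


dedup = Deduper()
try:
    dedup.deliver("evt-1", fail)
except RuntimeError:
    pass
results = [dedup.deliver("evt-1", lambda: None) for _ in range(2)]
print(results)  # ['handled', 'duplicate']
```

With a single "seen" set, the failed first attempt would have blocked its own
retry.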

Anyone who can create a session in your workspace with this `environment_id`
gets a Sandbox on your Modal bill. The environment is the unit of trust.
