# OpenShell issues found building this project

Issues found while running this reference implementation against NVIDIA OpenShell, for
OpenShell's maintainers to confirm and fix. Each entry says what was run, what happened,
what was expected and, where there is a workaround, what this repository does in the
meantime. When an issue is fixed upstream, the workaround it names can go.

Unless marked otherwise, all were seen on **OpenShell 0.1.2** (gateway, supervisor and
sandbox images `:0.1.2`, docker compute driver, gateway in a container with mTLS), on
Docker Desktop 29.8 / Apple silicon, with the configuration in `stack/openshell/`.

| # | Issue | Impact here |
|---|---|---|
| 1 | [OCSF JSON is never written under the docker driver](#1-ocsf-json-is-never-written-under-the-docker-driver) | No structured audit trail; evidence parsed from text instead |
| 2 | [The log stream carries OCSF events as text only](#2-the-log-stream-carries-ocsf-events-as-text-only) | Evidence must be parsed from agent-influenced text |
| 3 | [The policy advisor guide never reaches the workload](#3-the-policy-advisor-guide-never-reaches-the-workload) | Agents cannot file proposals without it |
| 4 | [Draft policies carry both `port` and `ports`, which the prover rejects](#4-draft-policies-carry-both-port-and-ports-which-the-prover-rejects) | Every proposal was unprovable |
| 5 | [`config preflight` passes a docker-driver TLS config that cannot start](#5-config-preflight-passes-a-docker-driver-tls-config-that-cannot-start) | Gateway crash-loops after a clean preflight |
| 6 | [A crash-looping gateway leaves a container that blocks its next start](#6-a-crash-looping-gateway-leaves-a-container-that-blocks-its-next-start) | Manual cleanup needed |
| 7 | [Denied connections are refused, not answered with the documented 403](#7-denied-connections-are-refused-not-answered-with-the-documented-403) | Agents get no structured reason |
| 8 | [Docker Desktop needs the gateway on the VM's host network; undocumented](#8-docker-desktop-needs-the-gateway-on-the-vms-host-network-undocumented) | Setup trap on macOS |
| n/a | [Not an issue: binary rules extend to child processes](#not-an-issue-binary-rules-extend-to-child-processes) | Listing a shell or interpreter covers everything it starts |
| n/a | [Not yet re-checked on 0.1.2: sandbox JWT expiry](#not-yet-re-checked-on-012-sandbox-jwt-expiry) | Avoided by leaving `ttl_secs` unset |

## 1. OCSF JSON is never written under the docker driver

**Run:** set `ocsf_json_enabled=true` globally (`openshell settings set --global --key
ocsf_json_enabled --value true`), create a sandbox, make a network request from it.

**Happened:** the supervisor logs `OCSF JSONL logging toggled`, but no
`/var/log/openshell-ocsf.*.log` exists in either the supervisor or the workload
container. The supervisor container runs as `65534:65534` with a read-only root
filesystem, and its `/var/log` is empty and root-owned; the workload container's
`/var/log` has no OpenShell files. No error is logged.

**Expected:** the JSONL file the OCSF JSON export docs describe ("written to
`/var/log/openshell-ocsf.YYYY-MM-DD.log` inside the sandbox"), on a writable path, or a
startup error saying export is unavailable.

**Here:** `agentpolicy collect-audit` takes evidence from the gateway's log stream instead
(ARCHITECTURE.md, Evidence).
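
A minimal sketch of the startup check this issue asks for. The function name and error
text are hypothetical, not OpenShell's; only the file name pattern comes from the docs
quoted above.

```python
import datetime
import os
from pathlib import Path


def ocsf_log_path(log_dir: str, day: datetime.date) -> Path:
    """Hypothetical check: return the day's JSONL path, or fail loudly."""
    # os.access returns False for a missing directory, one this user cannot
    # write to, or one on a read-only filesystem.
    if not os.access(log_dir, os.W_OK | os.X_OK):
        raise RuntimeError(f"OCSF JSON export unavailable: cannot write to {log_dir}")
    return Path(log_dir) / f"openshell-ocsf.{day.isoformat()}.log"
```

Run as `65534:65534` against the supervisor's `/var/log`, a check like this should raise
instead of leaving export silently off.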

## 2. The log stream carries OCSF events as text only

**Run:** `WatchSandbox` / `GetSandboxLogs` for a sandbox with network activity.

**Happened:** OCSF events arrive as `SandboxLogLine`s with `level: "OCSF"` and the
shorthand in `message`, e.g. `NET:OPEN [INFO] ALLOWED /usr/bin/curl(0) ->
example.com:443 [policy:r engine:opa]`. The `fields` map, documented as "structured
key-value fields from the tracing event", is empty on every line.

**Expected:** the event's structured data (ideally its full OCSF JSON) in `fields` or a
dedicated field. The shorthand interleaves text the sandboxed program chooses (binary
path, host, request path) with the supervisor's verdict, so any consumer that turns it
into evidence has to defend against injected text. Structured fields would remove the
need.

**Here:** the parser in `src/agentpolicy/shorthand.py` defends against injected text.
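
A minimal sketch of one such defense, not this repository's parser: match the whole line
against a fixed grammar, so the verdict is read only from its own position. The grammar
is inferred from the single `ALLOWED` line above; that `DENIED` lines share its shape is
an assumption, and `parse_net_open` is a hypothetical name.

```python
import re
from typing import Optional

# Assumed grammar, inferred from one sample line. Binary and host may not contain
# whitespace, so text the program chooses cannot spill into another position.
_NET_OPEN = re.compile(
    r"NET:OPEN \[(?P<severity>[A-Z]+)\] (?P<verdict>ALLOWED|DENIED) "
    r"(?P<binary>\S+)\(\d+\) -> (?P<host>[^\s:]+):(?P<port>\d+) "
    r"\[(?P<detail>[^\[\]\n]*)\]"
)


def parse_net_open(message: str) -> Optional[dict]:
    """Hypothetical parser: return the fields, or None if the line does not fit."""
    match = _NET_OPEN.fullmatch(message)
    return match.groupdict() if match else None


# A denied binary whose path contains the word ALLOWED: a substring test is fooled,
# while the full match rejects the line.
forged = ("NET:OPEN [MED] DENIED /tmp/a ALLOWED /usr/bin/curl(0) -> "
          "example.com:443 [reason:transparent_tcp_policy_denied]")
print("ALLOWED" in forged, parse_net_open(forged))  # True None
```

A caller should record a `None` as an unparsed event rather than drop it; otherwise a
program could hide its own denials by choosing a path with a space in it.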

## 3. The policy advisor guide never reaches the workload

**Run:** create a sandbox from a non-root image (here, user 1000) and look for
`/etc/openshell/skills/policy_advisor.md` from inside it.

**Happened:** the file exists in neither the workload container nor the supervisor
container. `install_static_skills()` writes under `/` of whichever process runs it;
under the docker driver the workload runs non-root with no capabilities and cannot
create `/etc/openshell`, and no error is logged. Agents told to read the guide found
`policy.local` but would not guess its API, so they filed no proposals.

**Expected:** the guide (and `AGENTS.md`) present in the workload, e.g. staged into the
workload's filesystem the way the sandbox binary is.

**Here:** the sandbox image copies 0.1.2's guide in (`sandbox/openshell-skills/`).
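
A minimal sketch of staging, assuming a process that can write to the workload's root
filesystem before the workload starts. `stage_guide` and its parameters are
hypothetical; only the destination path comes from this issue.

```python
import shutil
from pathlib import Path

# Relative, so it resolves under the workload's root and not the caller's "/".
GUIDE = Path("etc/openshell/skills/policy_advisor.md")


def stage_guide(source: Path, workload_root: Path) -> Path:
    """Hypothetical helper: copy the guide into the workload's filesystem."""
    target = workload_root / GUIDE
    # A failure here (e.g. PermissionError) propagates instead of being swallowed.
    target.parent.mkdir(parents=True, exist_ok=True)
    shutil.copyfile(source, target)
    target.chmod(0o644)  # world-readable file, so a non-root user can open it
    return target
```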

## 4. Draft policies carry both `port` and `ports`, which the prover rejects

**Run:** `GetDraftPolicy` for a sandbox with a pending proposal, then
`openshell-prover check` of its `candidate_effective_policy` (converted to YAML) against
a boundary.

**Happened:** every endpoint in the gateway's policies, including the proposal's rule,
has both `port: 443` and `ports: [443]`. The prover answers `unsupported`:
`candidate policy rule '<name>' has no unambiguous host and port`. Every proposal was
therefore unprovable.

**Expected:** the gateway and prover to agree on one form: the gateway emitting a single
form, or the prover accepting `port` equal to the single element of `ports`.

**Here:** `src/agentpolicy/convert.py` emits one form, and refuses a rule whose two fields
disagree.
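
A minimal sketch of that conversion, not the code in `convert.py`. Keeping `port` rather
than `ports`, the `host` field name and the function name are all assumptions.

```python
def single_port_form(endpoint: dict) -> dict:
    """Hypothetical helper: return a copy of the endpoint with one port field."""
    result = dict(endpoint)
    if "port" in result and "ports" in result:
        # The fields agree only if `ports` is exactly the one value in `port`.
        if result["ports"] != [result["port"]]:
            raise ValueError(f"port and ports disagree: {endpoint}")
        del result["ports"]  # assumption: `port` is the form to keep
    return result


print(single_port_form({"host": "example.com", "port": 443, "ports": [443]}))
# {'host': 'example.com', 'port': 443}
```

Refusing a mismatch matters: picking either field could hand the prover a narrower rule
than the one the gateway enforces.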

## 5. `config preflight` passes a docker-driver TLS config that cannot start

**Run:** write a v2 gateway config with `compute_driver = "docker"`, TLS on
(`OPENSHELL_TLS_CERT`/`_KEY`/`_CLIENT_CA`) and `gateway_jwt`, but no `guest_tls_*`; run
`openshell-gateway --config … config preflight`, then start the gateway.

**Happened:** preflight exits 0. Startup fails with `gateway TLS requires guest_tls_ca,
guest_tls_cert, and guest_tls_key in [openshell.gateway] when using the docker compute
driver`, and the container restarts in a loop. The docker deployment example
(`deploy/docker/gateway.toml`) does not mention these keys.

**Expected:** preflight to report the missing keys, and the docker example to show them
for a TLS gateway.

**Here:** `stack/openshell/gateway.toml` sets them.
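
A minimal sketch of the missing preflight rule, read off the startup error above. The
function is hypothetical.

```python
from typing import Mapping

GUEST_TLS_KEYS = ("guest_tls_ca", "guest_tls_cert", "guest_tls_key")


def missing_guest_tls(gateway: Mapping, compute_driver: str, tls_on: bool) -> list:
    """Hypothetical check; `gateway` is the parsed [openshell.gateway] table."""
    if compute_driver != "docker" or not tls_on:
        return []
    # Absent and empty values both count as missing.
    return [key for key in GUEST_TLS_KEYS if not gateway.get(key)]
```

A non-empty result is the point at which preflight would exit non-zero and name the keys.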

## 6. A crash-looping gateway leaves a container that blocks its next start

**Run:** let the gateway fail at startup a few times (issue 5), fix the config, restart.

**Happened:** startup fails with `failed to create extractor container …: Conflict. The
container name "/openshell-supervisor-extract-1-0" is already in use`. A stopped
extractor container from an earlier attempt is left behind and must be removed by hand.

**Expected:** the extractor container removed on failure, or reused or replaced on the
next start.
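
A minimal sketch of the manual cleanup: take the container name from the conflict error
and build the `docker rm` call for it. The helper is hypothetical, and it matches only
`openshell-supervisor-extract-1-0`, the one name seen here.

```python
import re
from typing import Optional

# Restricting to the name seen above keeps the helper away from other containers.
_CONFLICT = re.compile(
    r'container name "/?(openshell-supervisor-extract-1-0)" is already in use'
)


def cleanup_command(error: str) -> Optional[list]:
    """Hypothetical helper: the command that removes the leftover extractor."""
    match = _CONFLICT.search(error)
    # No -f: docker then refuses to remove a container that is still running.
    return ["docker", "rm", match.group(1)] if match else None
```

The result can be passed to `subprocess.run(command, check=True)` before restarting the
gateway.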

## 7. Denied connections are refused, not answered with the documented 403

**Run:** from a sandbox, `curl https://example.com/` with no rule allowing it.

**Happened:** curl fails immediately with `curl: (7) Failed to connect to example.com
port 443`; the supervisor logs `NET:OPEN [MED] DENIED …
[reason:transparent_tcp_policy_denied]`. The logging docs describe the HTTP CONNECT proxy
answering a denial with an HTTP error and a JSON body, which a client or agent can read
for the reason.

**Expected:** either that structured answer, or docs saying that under the docker
driver's transparent mode a denial is a refused connection and the reason is available
only from `policy.local` (`/v1/denials`).
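
A minimal sketch of what a client in the sandbox could do today: on a refused
connection, ask `policy.local` for the denials. The policy advisor guide gives the call as
`GET /v1/denials?last=10` at `http://policy.local`, the response is passed on as text
because the denials come back as raw shorthand log lines, and `fetch` is a hypothetical name.

```python
import urllib.error
import urllib.request

DENIALS_URL = "http://policy.local/v1/denials?last=10"


def fetch(url: str, open_url=urllib.request.urlopen) -> bytes:
    """Hypothetical client: attach recorded denials to a refused connection."""
    try:
        with open_url(url, timeout=10) as response:
            return response.read()
    except urllib.error.URLError as err:
        if not isinstance(err.reason, ConnectionRefusedError):
            raise  # HTTP errors, DNS failures and timeouts pass through unchanged
        with open_url(DENIALS_URL, timeout=10) as response:
            denials = response.read().decode("utf-8", errors="replace")
        raise ConnectionRefusedError(f"{url} refused; denials: {denials}") from err
```

A refusal alone does not show that policy caused it, so the client still has to find its
own request among the denials.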

## 8. Docker Desktop needs the gateway on the VM's host network; undocumented

**Run:** the docker driver on Docker Desktop for macOS, with the gateway published on a
host port as in `deploy/docker/`.

**Happened:** each sandbox's supervisor container uses host networking and dials the
gateway at `127.0.0.1:<port>`, which on Docker Desktop is the Linux VM's loopback, not
the Mac's. A gateway published on a host port is reachable from the Mac but not from the
supervisors. The supervisors reach it only when it also runs on the VM's host network,
and then the Mac cannot.

**Expected:** the docker deployment docs to cover Docker Desktop: run the gateway with
`network_mode: host` and reach it from containers on the same network.

**Here:** the gateway runs with host networking (`stack/openshell/docker-compose.yml`),
and the CLI, prover and agentpolicy run in an ops container beside it (`scripts/ops`).
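
A minimal probe for telling the two loopbacks apart. `can_connect` is a hypothetical
name; it tests only that a TCP connection opens, not the mTLS handshake.

```python
import socket


def can_connect(port: int, host: str = "127.0.0.1", timeout: float = 2.0) -> bool:
    """Hypothetical probe: True if something accepts TCP connections on host:port."""
    try:
        with socket.create_connection((host, port), timeout=timeout):
            return True
    except OSError:  # refused, unreachable or timed out
        return False
```

Run it with the gateway's port once on the Mac and once in a container started with
`docker run --network host`. The second result is the supervisors' view; in the setup
described here the two should disagree.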

## Not an issue: binary rules extend to child processes

A process not in a rule's `binaries` can use the rule's endpoints if any ancestor is
listed. That held on **0.0.116** and holds on 0.1.2. An earlier version of this file
called it resolved in 0.1.2, but that came from a mistake in the test: given a lone
command, `bash -c 'curl …'` execs it rather than forking, so curl replaced bash and had
no bash ancestor.

Checked on 0.1.2 (Linux x86-64, Docker Engine 29.9, the supervisor logging
`require_binary_identity:true`) with a rule allowing only `/usr/bin/bash` to reach a host:

| Run | Decision |
|---|---|
| `bash -c 'exec 3<>/dev/tcp/HOST/443'` | `ALLOWED /usr/bin/bash` |
| `bash -c 'curl …; true'` (curl is a child of bash) | `ALLOWED /usr/bin/curl … [policy:bash_only]` |
| `bash -c 'sh -c "curl …; true"; true'` (a grandchild) | allowed |
| `curl …` | `DENIED /usr/bin/curl` |
| `sh -c 'curl …; true'` | `DENIED /usr/bin/curl` |
| `bash -c 'curl …'`, `bash -c 'exec curl …'` (bash replaced by curl) | `DENIED /usr/bin/curl` |

Containment proofs are unaffected, since both policies in a proof are read the same way.
What it changes is how to write a rule: listing a shell or an interpreter covers
everything it starts.
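
A minimal model that reproduces the decisions in the table, not OpenShell's matching
logic. A process is its chain of binaries from oldest ancestor to itself; the helper
names are hypothetical.

```python
BASH, CURL = "/usr/bin/bash", "/usr/bin/curl"
SH = "sh"


def spawn(chain: list, binary: str) -> list:
    """fork + exec: the parent stays in the chain as an ancestor."""
    return chain + [binary]


def exec_in_place(chain: list, binary: str) -> list:
    """exec without fork: the new binary replaces the last entry."""
    return chain[:-1] + [binary]


def allowed(binaries: set, chain: list) -> bool:
    """Hypothetical model: the process itself or any ancestor is listed."""
    return any(binary in binaries for binary in chain)


rule = {BASH}
print(allowed(rule, spawn([BASH], CURL)))             # True: child of bash
print(allowed(rule, spawn(spawn([BASH], SH), CURL)))  # True: grandchild
print(allowed(rule, spawn([SH], CURL)))               # False: no bash ancestor
print(allowed(rule, exec_in_place([BASH], CURL)))     # False: bash was replaced
```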

## Not yet re-checked on 0.1.2: sandbox JWT expiry

On **0.0.116**, with `gateway_jwt.ttl_secs` set, a sandbox older than the TTL lost its
supervisor-to-gateway channel (`ExpiredSignature`): log and denial flushes stopped,
policy refresh stopped, and `sandbox exec` failed. Nothing renewed the token. This
project leaves `ttl_secs` unset; with it set, any sandbox that outlives the TTL would be
exposed to this.
