# NVIDIA OpenShell: a signed ceiling on each agent's network access, proved before anything runs

[`../openshell/`](../openshell/) runs each Claude Managed Agents session's
tools in an [NVIDIA OpenShell](https://docs.nvidia.com/openshell/latest/about/overview)
sandbox, and every session gets the same `policy.yaml`. That stops being
enough with a second kind of agent. Someone has to decide what each kind may
reach. Something has to hold every sandbox to that decision, including the
ones that were edited by hand at 2 a.m. And you need a way to find out what a
new agent needs that is not "open everything and read the logs".

This directory is a reference for those three things:

- **A ceiling.** One file per kind of agent says the most network access any
  of its sessions may ever hold. A person writes it and signs it. Nothing here
  accepts one that is unsigned or changed since. OpenShell calls this file a
  boundary policy.
- **A proof.** No sandbox gets a worker until its policy is proved to allow
  nothing the ceiling does not. The proof runs on the policy file before the
  sandbox is made, on what the gateway made of that file afterwards, and on
  the live policy each time the sandbox is reused.
  The same proof runs in CI on every policy change. The decision is made by
  OpenShell's own prover (`openshell-prover`), a solver that reasons over
  both policies, so it covers every request the policy could allow and not
  only the ones a test thought of.
- **A record.** Every proof, decision, stop and change of policy is a line in
  one ledger, and every connection OpenShell allowed or denied is kept beside
  it, each with the session and agent it concerns.

You use it in two phases:

| | **Discover** (staging) | **Run** (production) |
|---|---|---|
| The question | What does this agent need? | Is it held to what we agreed? |
| Proposals | On. A blocked agent proposes a rule, and it is approved only if the policy with that rule still proves inside the ceiling (**grow**). | Off. A blocked agent stays blocked and says so. |
| Starting policy | **Promote** and **shrink** turn what sessions used, and stopped using, into a diff of `policy.yaml`. A person reads it and merges it. | Frozen. It changes by a reviewed commit, proved in CI. |
| Services | Dispatcher, reviewer, audit collector | Dispatcher, audit collector. The reviewer only answers "no". |

The ceiling is the security boundary, in both phases. Growing, promoting and
shrinking keep an agent's standing access close to what it uses, which limits
what an accident can touch. They are no defence against an agent that has been
turned against you: it can ask for anything inside the ceiling and be given
it. So sign only a ceiling you would accept an agent holding all of, and read
[Threat model](ARCHITECTURE.md#threat-model) before you rely on this.

**Use this if** you run several kinds of agents on sandboxes you host, the
person who decides their limits is not the one who operates them, and you need to show
afterwards that the limits held. **Look elsewhere if** one static `policy.yaml`
covers your agents (`../openshell` is that), if you run sandboxes on more than
one host (see [Limits](#limits)), or if your agents' risk is in MCP servers or
web tools, which never pass through a sandbox.

```
   a person signs                                agentpolicy proves, with openshell-prover
   policy/profiles/<p>/ceiling.yaml  ─────▶  starting policy      ⊆ ceiling   before a sandbox is made, and in CI
                                             the sandbox's policy ⊆ ceiling   after it is made, and at every reuse
                                             policy + proposal    ⊆ ceiling   every approval     (Discover)
                                             promoted             ⊆ ceiling   every promotion    (Discover)
                                             shrunk ⊆ previous    ⊆ ceiling   every shrink       (Discover)
```

It plugs into `../openshell/on-work.sh` through that script's policy hook
(`ON_WORK_HOOK`, see its README), so the poller, the sandbox lifecycle and the
token handling are that quickstart's own. What you would own if you adopt it
is about 3,900 lines of Python (`src/agentpolicy/`), an 80-line hook, and the
policy files. [`ARCHITECTURE.md`](ARCHITECTURE.md) explains the design and the
trust boundaries. [`ISSUES.md`](ISSUES.md) lists the OpenShell issues found
building it.

## Run the demo

The demo is the Discover phase on one laptop. Run
[`../openshell/`](../openshell/) first: it installs OpenShell 0.1.2, checks
Docker, `jq` and the `ant` CLI, and shows one sandbox per session working.
This directory needs those plus Python 3.11 or later.

There are two ways to run the gateway. The steps below use the one
`../openshell` installs. The other runs it in Docker, for machines where
OpenShell's binaries cannot run: see the
[appendix](#appendix-running-the-gateway-in-docker). The whole demo has run
end to end only the second way ([Status](#status)).

**1. Install agentpolicy and run its tests.** They need no API access and no
OpenShell.

```sh
cd managed-agents/self-hosted-sandboxes/openshell-policy
make dev     # .venv with agentpolicy, and the OpenShell gRPC client generated
make test
source .venv/bin/activate    # puts `agentpolicy` on your PATH for the commands below
```

**2. Sign the demo profile's ceiling.** `policy/profiles/hello/ceiling.yaml`
lets curl read `example.com` and nothing else.

```sh
make keys    # a demo copy of policy/ in state/demo, a local key trusted there; signs every ceiling
make check   # verifies each signature and proves each profile's grants inside its ceiling
```

**3. Create the agents and the environment.** `make apply` runs `ant apply`
on `agents/` and `environments/` (the demo agent, the reviewer, and an
environment for each), then maps the worker environment to the `hello`
profile. Once it has run, mint a key for that environment in the Console
(Environments, the environment `ant apply` just created, Keys) and put it in
`.env`. A file is fine for the demo. In production, keep the key in a secrets
manager.

```sh
make apply
cp .env.example .env    # uncomment ANTHROPIC_ENVIRONMENT_KEY= and set it
```

**4. Configure the gateway, build the images, and check enforcement.**

```sh
make openshell-settings    # proposals on, gateway auto-approval off, OCSF JSON on
make image                 # ../openshell's image, and this one on top of it
make enforce-check         # one throwaway sandbox, four requests, four "ok" lines
```

`make enforce-check` is the one step that tests your host and not this code.
A proof compares two files. Whether the sandbox then holds the line depends on
where it runs: behind an egress proxy that intercepts TLS, for example,
OpenShell sees no requests, and method and path limits are not enforced. The
check sends a read, a write, a request to another host and a request from
another program, and looks for OpenShell's own decision on each.
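
A rough sketch of how such a check can be graded, not the contents of
`scripts/enforce-check.sh`. The probe names, the expected outcomes and the
output format are assumptions. The point is that a probe with no recorded
decision fails, since that is what an unenforced limit looks like.

```python
# Assumed outcomes for a sandbox allowed one read-only rule.
EXPECTED = {
    "read": "allowed",
    "write": "denied",
    "other host": "denied",
    "other program": "denied",
}


def grade(decisions: dict[str, str]) -> list[str]:
    """One line per probe. `decisions` maps a probe to the decision recorded for it."""
    lines = []
    for probe, want in EXPECTED.items():
        got = decisions.get(probe, "no decision recorded")
        lines.append(f"ok {probe}" if got == want else f"FAIL {probe}: {got}")
    return lines


# Hypothetical run where only connection-level decisions were recorded.
print("\n".join(grade({"other host": "denied", "other program": "denied"})))
```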

**5. Start the services**, each in its own terminal and left running:

```sh
make dispatcher    # ../openshell's poller and on-work.sh, with dispatcher/hook.sh deciding each session's policy
make reviewer      # decides every proposal: proof first, then the review mode
make audit         # collects every sandbox's allowed decisions (the evidence promote and shrink use) and its denied ones
```

**6. Run the demo.** It creates two sessions with your own credentials (`ant
auth login`, or `ANTHROPIC_API_KEY`), as `../openshell` does.

```sh
make demo
```

1. The first session's agent is blocked on `example.com`, proposes a
   read-only rule for curl, and the reviewer approves it: inside the ceiling.
   It is then blocked on `api.github.com`, proposes a rule, and the reviewer
   rejects it with the prover's counterexample as the reason: outside the
   ceiling. The agent reports the refusal. The reviewer's terminal shows one
   line for each, ending `approved (within_ceiling)` and
   `rejected (outside_ceiling)`.
2. `agentpolicy promote` prints the example.com grant as a diff of the
   profile's `policy.yaml`, because the session used it. The script then
   applies it, standing in for the person who would read it.
3. The second session reads example.com with no proposal at all.
4. `agentpolicy shrink` shows which starting grants would be removed for
   disuse. With too little evidence for its window it refuses: missing
   evidence is not evidence of disuse.

`make status` and `state/ledger.jsonl` show every decision, grant, promotion,
shrink and stop. `state/denied/` holds the connections OpenShell refused, up
to 5 MB a session.

**To clean up**, stop the three services with Ctrl-C, then:

```sh
openshell sandbox list --selector app=openshell-policy --names | while read -r name; do openshell sandbox delete "$name"; done
rm -rf state/demo state/ocsf state/denied state/audit state/ledger.jsonl state/environments.yaml
```

The agents and environments `make apply` created stay in your workspace until
you archive them in the Console.

The sandbox is the control this demo shows. The demo agent leaves `bash` on
the toolset's default `always_allow` and its sessions have no budget. For your
own agents, set both as the
[security guide](https://platform.claude.com/docs/en/managed-agents/secure-deployment)
describes. Tool calls are not recorded here: they are in the session's own
event stream, which joins to these files by session id.

## Your own agents

The demo never changes the tracked `policy/` tree: `make keys` copies it to
`state/demo/`, and every `make` target uses that copy while it exists.
**Remove `state/demo/` before you start on your own profiles.** `make check`
and `make sign` say when they are reading the copy, and fail if `policy/` has
changed since it was made. `agentpolicy status` prints the policy directory
and ledger it used.

### Set up a profile

1. **Make a signing key**, on the policy owner's machine and not on the
   sandbox host: `agentpolicy ceiling keygen --key <file> --identity
   <you@corp>`. It prints the entry to add to `policy/signers.yaml`.
2. **Create the profile**: `policy/profiles/<name>/ceiling.yaml`, `task.md`
   with one paragraph on what the agent does (the Claude reviewer reads it),
   and an empty `policy.yaml` (`network_policies: {}`). See
   [Writing a ceiling](#writing-a-ceiling).
3. **Sign it, then check it**: `make sign PROFILE=<name> KEY=<file>
   SIGNER=<you@corp>`, then `make check`, after every edit.
4. **Give it an environment.** Each kind of agent runs in a self-hosted
   environment of its own, and the operator maps that environment to the
   profile on the sandbox host: `agentpolicy environment set <env_id>
   <name>`. An environment nobody mapped gets no worker. Whoever creates a
   session chooses its environment, and so its profile, so list the agents a
   profile admits (`profiles.<name>.agents` in `agentpolicy.yaml`). Nothing
   in a session's or an agent's metadata is read.
5. **Turn the agent's `web_fetch` and `web_search` off**, and give it no MCP
   servers. They run on Anthropic's side, outside any sandbox policy. The
   dispatcher reads the agent as this session resolved it, overrides included,
   and refuses the session if any is on. `profiles.<name>.outside_routes:
   true` accepts them, and with them a way out that the ceiling does not
   govern.
6. **Protect the trust root.** Have the policy owner own `policy/`,
   `agentpolicy.yaml` and the directories above them, run the services as a
   dedicated account that can write only `state/`, and set
   `protect_signers: true`. The services then refuse to run if that account could edit
   or replace `signers.yaml`. `promote` and `shrink` with `--apply`, `check` and
   `ceiling` are for a person who can write `policy/`.

### Discover

Do this in staging, on tasks you chose, with nothing in reach that you would
mind the agent touching.

1. Set `profiles.<name>.proposals: true` and start all three services.
2. Run the agent on real tasks. Each rule it asks for is decided at once; see
   [Review modes](#review-modes).
3. `agentpolicy promote --profile <name>` prints the grants that sessions were
   given and then used, as a diff of `policy.yaml`, proved inside the ceiling.
   **Read it.** It changes what every later session of this kind of agent
   starts with, on the word of the sessions that asked. `--apply` works the
   plan out again before writing it, so what it writes can differ from what
   you read: read `git diff` before you commit.
4. `agentpolicy shrink --profile <name>` prints the starting grants no session
   used in the window (14 days by default), the same way. It refuses when the
   evidence has holes. A rule used less often than the window, such as a
   monthly job's, looks unused: keep it by not applying that part.
5. Repeat until promote has nothing to add.

Neither command belongs on a schedule with `--apply`. Run them by hand or have
a job open a pull request with the diff.
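
The selection behind the two commands can be sketched as set operations on
rule names. The function signatures, rule names and dates are hypothetical, and
the sketch leaves out the proof against the ceiling that follows each
selection.

```python
from datetime import date, timedelta


def promote(granted: set[tuple[str, str]], used: set[tuple[str, str]], starting: set[str]) -> set[str]:
    """Rules some session was both given and used. Pairs are (session, rule)."""
    return {rule for _, rule in granted & used} - starting


def shrink(starting: set[str], last_used: dict[str, date], gaps: list[date],
           today: date, window_days: int = 14) -> set[str]:
    """Starting rules with no use in the window. Refuses if the window has a gap."""
    since = today - timedelta(days=window_days)
    if any(gap >= since for gap in gaps):
        raise ValueError("evidence has a gap inside the window")
    # A rule with no recorded use at all counts as unused.
    return {rule for rule in starting if last_used.get(rule, date.min) < since}


granted = {("s1", "read_example"), ("s1", "read_docs")}
used = {("s1", "read_example")}
print(promote(granted, used, starting=set()))  # {'read_example'}

today = date(2025, 6, 30)
last_used = {"read_example": date(2025, 6, 29), "monthly_export": date(2025, 6, 1)}
print(shrink(set(last_used), last_used, [], today))  # {'monthly_export'}
```

The monthly rule is listed although it is still needed, which is why a person
reads the diff.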

### Freeze

Commit `policy.yaml`. Set `proposals: false` (the default) and restart the
reviewer, which reads `agentpolicy.yaml` only when it starts. Narrow the ceiling
to what Discover showed the agent needs, with room only for what you expect it
to need next, and sign it again. A ceiling much wider than the starting policy
buys nothing in Run, where nothing can grow into it.

### Run

- **CI** runs `agentpolicy check` on every change to `policy/`, with the real
  prover on `PATH`. `.github/workflows` in this repository installs it pinned
  by checksum.
- **The dispatcher** proves each sandbox before its worker starts, as above.
- **The audit collector** keeps running. Its records are your evidence of what
  the agent did reach.
- **The reviewer** is optional. Without it a proposal waits unanswered, since
  the gateway is set never to approve by itself. With it the agent is told no
  at once, and the circuit breaker (see [Stopping](#stopping)) works.
- **Shrink** is a report: run it without `--apply` and let a person decide.
- When the agent needs more, that is a change to `policy.yaml` in a pull
  request, or a return to Discover in staging.

A change to a ceiling or a starting policy reaches new sandboxes only. A
sandbox that already exists keeps its rules, and is checked against the
ceiling, not the new starting policy, at its session's next work item. After
you narrow either, stop the sessions that were already running.

## Writing a ceiling

Write it the way the prover can compare it: exact binaries, exact hosts,
`protocol: rest` with `enforcement: enforce`, and explicit methods and paths
wherever the host serves more than you need.

- **Every host you allow is a way out.** `access: read-only` means the methods
  GET, HEAD and OPTIONS on every path. It does not mean nothing leaves: a
  query string, a header or a GET body carries data to whoever runs the host.
- **A host is not a tenant.** Allowing `github.com` or an object store allows
  every account on it, including one the attacker owns, reached with
  credentials the attacker supplies in the prompt. Pin the paths to your
  organization (`/repos/<org>/**`), and allow write methods on a shared host
  only under such a path.
- **A rule covers the programs it lists and every program they start.** Never
  list a shell or an interpreter unless the task is that program. List only
  binaries under read-only paths, never `/workspace` or `/tmp`: a binary there
  is whatever the agent puts there.
- **A WebSocket upgrade ends inspection.** Once a server answers 101, OpenShell
  relays bytes both ways with no further checks. Do not allow a host that
  offers one unless you accept that.
- **Deny rules belong in the ceiling only.** Give each a method and a path: if
  any deny rule lacks either, every proof against that ceiling fails. In a
  proposal or a starting grant they are left out of the proof, so the rule has
  to fit the ceiling on its allows alone.
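
Some of this advice can be checked mechanically before anyone signs. A minimal
sketch of such a lint, which is not part of this directory: `rule` is one entry
in the shape OpenShell stores under `network_policies`, and the interpreter list
is an incomplete example.

```python
from pathlib import PurePosixPath

WRITABLE = (PurePosixPath("/workspace"), PurePosixPath("/tmp"))
INTERPRETERS = {"sh", "bash", "python", "python3", "node"}  # not exhaustive


def lint(rule: dict) -> list[str]:
    """Problems in one rule: its binaries (each with a path) and its endpoints."""
    problems = []
    for binary in (PurePosixPath(b["path"]) for b in rule["binaries"]):
        if any(binary.is_relative_to(root) for root in WRITABLE):
            problems.append(f"{binary}: under a path the agent can write")
        if binary.name in INTERPRETERS:
            problems.append(f"{binary}: covers every program it starts")
    for endpoint in rule["endpoints"]:
        if "*" in endpoint["host"]:
            problems.append(f"{endpoint['host']}: not an exact host")
        if (endpoint.get("protocol"), endpoint.get("enforcement")) != ("rest", "enforce"):
            problems.append("not protocol: rest with enforcement: enforce")
    return problems


good = {"name": "example",
        "endpoints": [{"host": "example.com", "port": 443, "protocol": "rest",
                       "enforcement": "enforce", "access": "read-only"}],
        "binaries": [{"path": "/usr/bin/curl"}]}
bad = {**good, "binaries": [{"path": "/tmp/curl"}, {"path": "/usr/bin/bash"}]}

print(lint(good))       # []
print(len(lint(bad)))   # 2
```

It cannot judge the first two points or the WebSocket one: those depend on what
the host serves, which a person has to know.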

## What a proof says

A policy that proves inside its ceiling allows no binary, host, port, method
or path that the ceiling does not allow, for the rule shapes the prover
models. With OpenShell 0.1.2:

| Rule shape | The prover's answer | What agentpolicy does |
|---|---|---|
| `protocol: rest`, `enforcement: enforce`, an `access` preset or `rules` with method and path | Decides it | Follows it |
| No protocol, or `protocol: tcp` (host, port and binary only) | Decides it | Follows it. Against a REST ceiling rule, such a rule exceeds the ceiling. |
| `deny_rules` in a proposal or a grant | Subtracts them, including one with no path, which OpenShell does not enforce | Drops them before the proof |
| `enforcement: audit` or none, `tls: skip` | `unsupported` | Leaves it for a person |
| `allowed_ips` | Passes it | Leaves it for a person |
| A path with a wildcard in the middle (`/repos/*/x/**` against a wildcard ceiling) | May time out | Tries again, then leaves it for a person |
| Rules on query parameters; GraphQL, MCP, JSON-RPC options | `unsupported`, or not translated | Leaves it for a person |
| An exact host under a wildcard-host ceiling rule | `exceeds_boundary` | Rejects it. Use exact hosts in ceilings. |
| `credential_binding` | Not checked here | Not used. See [ARCHITECTURE.md](ARCHITECTURE.md#credential-injection). |

A proof says nothing about query strings, headers, bodies, or traffic after an
upgrade, and nothing about what the agent did with a request that was allowed.
It compares two files, so it is worth only as much as the independence of
their authors: a ceiling written by the person who writes the policy, or equal
to the policy, proves nothing. `tests/test_real_prover.py` pins the prover's answers
above, and CI runs it.
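
To see what falls outside a proof, reduce a request to the five things it
covers. A minimal sketch, assuming HTTPS on port 443; `modeled`, the curl path
and the URLs are hypothetical.

```python
from urllib.parse import urlsplit


def modeled(binary: str, method: str, url: str) -> tuple:
    """The binary, host, port, method and path. The query string is not among them."""
    parts = urlsplit(url)
    port = parts.port or 443  # assumption: HTTPS
    return (binary, parts.hostname, port, method, parts.path or "/")


harmless = modeled("/usr/bin/curl", "GET", "https://example.com/")
leaking = modeled("/usr/bin/curl", "GET", "https://example.com/?q=file-contents")

print(harmless == leaking)  # True
```

The two requests are the same in those terms, so a ceiling that allows the
first allows the second.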

## Review modes

Choose in `agentpolicy.yaml`. This matters only where proposals are on.

| `review.mode` | What happens to a proposal inside the ceiling |
|---|---|
| `manual` | Recorded as "recommend approve" and left for a person (`openshell rule approve`). |
| `auto-within-ceiling` | Approved, if OpenShell's own risk check also reports no findings. The demo's mode. |
| `claude` | Sent to the reviewer agent, which may approve, reject with guidance, or escalate. Experimental: see [Status](#status). |

In every mode a proposal outside the ceiling is rejected, one the prover cannot
decide is left for a person, and so is one that reaches a host and port in the
profile's `revoked.txt`. No mode lets anything past the ceiling.

OpenShell also files a draft of its own for every connection it denies: that
host and port, any method and path, named `allow_<host>_<port>`. Nobody asked
for those, so the reviewer rejects each without a proof (`gateway_draft`) and
does not count it against the session.
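
One way to read these rules is as an ordered decision in which the mode comes
last. A sketch, with `review` as this example's own helper.

```python
def review(verdict: str, mode: str, *, gateway_draft: bool = False,
           revoked: bool = False, risk_check_clean: bool = True) -> str:
    """Return what happens to the proposal. `verdict` is within_ceiling, outside_ceiling or unproven."""
    if gateway_draft:
        return "rejected (gateway_draft)"  # no proof is needed
    if verdict == "outside_ceiling":
        return "rejected (outside_ceiling)"
    if verdict != "within_ceiling":
        return "left for a person"  # anything not proved inside goes to a person
    if revoked:
        return "left for a person"
    # Only proposals proved inside the ceiling reach the mode.
    if mode == "manual":
        return "recommend_approve"
    if mode == "auto-within-ceiling":
        return "approved (within_ceiling)" if risk_check_clean else "not approved"
    if mode == "claude":
        return "sent to the reviewer agent"
    raise ValueError(f"unknown review mode: {mode}")


print(review("within_ceiling", "auto-within-ceiling"))  # approved (within_ceiling)
print(review("outside_ceiling", "claude"))              # rejected (outside_ceiling)
```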

The ceiling binds agentpolicy, not the gateway. A rule a person approves at
the gateway (`openshell rule approve`) or writes there (`openshell policy
update`) is live at once, with no proof. An approved proposal is recorded as a
grant. A policy update is not recorded at all. Either is checked only at the
session's next work item: a sandbox outside the ceiling is replaced, and one
the prover cannot decide gets no worker until a person removes the rule or
deletes the sandbox. So approve only what the ledger shows proved inside
(`recommend_approve`), and reject the rest with a reason the agent can act on.
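
A minimal sketch of that check at the next work item, including two other
cases this README gives for replacing a sandbox (a stop locked it down, or the
ledger has no record of it). The function and its parameters are this
example's own.

```python
def on_next_work_item(proof: str, *, in_ledger: bool = True, locked_by_stop: bool = False) -> str:
    """What to do with an existing sandbox, given the proof of its live policy."""
    if locked_by_stop or not in_ledger:
        return "replace"
    if proof == "inside":
        return "reuse"
    if proof == "outside":  # the prover said exceeds_boundary
        return "replace"  # the new sandbox starts from the starting policy
    return "no worker"  # no answer: waits for a person


for proof in ("inside", "outside", "no answer"):
    print(proof, on_next_work_item(proof))
```

Nothing calls this between work items, so a rule added at the gateway stays
live for the rest of the current one.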

## Taking access back

Delete the rule from the profile's `policy.yaml`, and add its destination to
`revoked.txt` beside it, one `host:port` a line. Both files are in git, so this
is a commit like any other.

The ledger keeps every grant ever approved, so without that line the next
promote would offer the rule again. With it, promote skips every grant that
reaches the destination, however the rule is named or spelled, and a proposal
for it waits for a person instead of being approved. Shrink adds a line, in the
same diff, for each destination it removes. Delete a line to give one back.
The match is on the text, so a wildcard host does not match the hosts under it.
When two rules reach one destination and only one of them goes, nothing is
listed, and promote will offer that rule again.
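
The matching, and both of its edge cases, can be sketched with sets of
`host:port` strings. The function names, rule names and hosts are hypothetical.

```python
def load_revoked(text: str) -> set[str]:
    """One host:port a line, blank lines ignored."""
    return {line.strip() for line in text.splitlines() if line.strip()}


def promotable(grants: dict[str, set[str]], revoked: set[str]) -> set[str]:
    """Grants (name -> destinations) that reach no revoked destination. Exact text match."""
    return {name for name, reaches in grants.items() if not reaches & revoked}


def lines_to_add(removed: list[set[str]], kept: list[set[str]]) -> set[str]:
    """Destinations that only removed rules reached."""
    return set().union(*removed) - set().union(*kept)


revoked = load_revoked("example.com:443\n*.example.org:443\n")
grants = {
    "renamed_rule": {"example.com:443"},  # skipped, whatever its name
    "api_rule": {"api.example.org:443"},  # the wildcard line does not match it
}
print(promotable(grants, revoked))  # {'api_rule'}

# Another rule still reaches the destination, so nothing is listed.
print(lines_to_add([{"example.net:443"}], [{"example.net:443"}]))  # set()
```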

Sandboxes that already hold the rule keep it until they are replaced, so stop
those sessions.

## Stopping

`agentpolicy stop` is the kill switch. It covers one session, every session
of an agent, of an environment or of a profile, or everything, on this
sandbox host:

```sh
agentpolicy stop --session sesn_... --reason "what happened"     # or --agent, --environment, --profile, --all
agentpolicy status                                              # lists the stops in force, and the ledger they are in
agentpolicy resume --session sesn_...                           # lifts the stop with that scope
```

A stop is recorded in the ledger first, and from then on the hook refuses
every session it covers and the reviewer decides nothing for them. Then each
running sandbox it covers has its network rules replaced with none and is
stopped, which ends the worker and every tool it runs, and each covered
session is sent `user.interrupt` so its turn ends. In testing the network
rules took about eight seconds to take effect. A sandbox whose agent has
killed its main process is deleted instead, because OpenShell 0.1.2 reports
stopping one as a success and leaves it running.

If a step fails the others still run, and the command says which failed and
exits non-zero. That includes the record: with a full disk the sandboxes are
still halted, and the command says in capitals that the dispatcher will go on
serving those sessions until the stop can be written.
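
A minimal sketch of that behavior: ordered steps, each run whatever happened to
the ones before it. The runner and the step names are hypothetical, and the
steps are stand-ins, with the first simulating a full disk.

```python
import errno
import sys
from collections.abc import Callable


def run_all(steps: list[tuple[str, Callable[[], None]]]) -> list[str]:
    """Run every step in order, report each failure, and return the failed names."""
    failed = []
    for name, step in steps:
        try:
            step()
        except Exception as err:  # one failure must not cancel the later steps
            failed.append(name)
            print(f"{name} failed: {err}", file=sys.stderr)
    return failed


def record_stop() -> None:
    raise OSError(errno.ENOSPC, "No space left on device")  # simulated


done: list[str] = []
failed = run_all([
    ("record", record_stop),
    ("clear network rules", lambda: done.append("clear network rules")),
    ("stop sandbox", lambda: done.append("stop sandbox")),
    ("interrupt session", lambda: done.append("interrupt session")),
])
exit_code = 1 if failed else 0
print(failed, exit_code)  # ['record'] 1
```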

**The stop is a line in one file.** `stop` prints the ledger it wrote to. A
dispatcher reading another ledger does not see the stop, so run the command
with the dispatcher's own config: without a config it refuses to run. See
[Limits](#limits) for what must never be done to that file.

The stop halts the sandboxes this host's gateway lists. Pollers on other
hosts, and the same agent's sessions on cloud environments, are untouched, and
nothing is held at the Managed Agents API. For that side (interrupt, archive,
rotate the environment key) see
[Set limits and a way to stop](https://platform.claude.com/docs/en/managed-agents/secure-deployment#set-limits-and-a-way-to-stop)
in the security guide.

`resume` lifts only the stop with the same scope: after `stop --all`,
`resume --session` leaves that session stopped. A sandbox a stop locked down
is replaced, not reused, when its session next runs. The new one starts from
the profile's current starting policy, so the rules that session was granted
and everything in its `/workspace` are gone. While a stop stands, promote
leaves the covered sessions' grants out.

While a stop stands, each covered session the API hands out is refused, and
its work item is left `stopping`, which nothing releases on its own. `resume`
force-stops those items and sends each such session `user.interrupt`, which
closes the tool call it was refused on, so its next message runs. `stop`,
`resume` and the reviewer use your own credentials for these calls (`ant
auth login` or `ANTHROPIC_API_KEY`); without any, they do the rest and say
what they could not do.

The reviewer stops sessions itself through the same path. `breaker` in
`agentpolicy.yaml` stops a session after `max_rejections` rejected proposals
(3 by default), counted since it was last resumed, or at the first decision
with a code in `stop_on` (`suspicious`, the Claude reviewer's code, by default). With
proposals off every proposal is a rejection, so an agent that keeps asking is
stopped at the third.
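
A minimal sketch of the count after a decision, over one session's decisions
since it was last resumed, in order. `gateway_draft` rejections are left out, as
[Review modes](#review-modes) says.

```python
def breaker_trips(decisions: list[tuple[str, str]], max_rejections: int = 3,
                  stop_on: frozenset[str] = frozenset({"suspicious"})) -> bool:
    """True if the session should be stopped after its latest (action, code) decision."""
    rejections = 0
    for action, code in decisions:
        if action == "reject" and code != "gateway_draft":
            rejections += 1
    flagged = decisions[-1][1] in stop_on
    return flagged or rejections >= max_rejections


no = ("reject", "outside_ceiling")
draft = ("reject", "gateway_draft")

print(breaker_trips([no, no, draft]))               # False
print(breaker_trips([no, no, no]))                  # True
print(breaker_trips([("escalate", "suspicious")]))  # True
```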

## Limits

- **One sandbox host.** The ledger, the stops, the evidence and the starting
  grants are files on one machine. A second host has its own, so a stop on one
  does not reach the other, and shrink on one would remove a rule used only on
  the other. Running a fleet needs those four in a shared store, which is not
  built here.
- **The ledger is state, not a log.** Stops, breaker counts, which proposals
  were decided and which sandboxes agentpolicy made are all read from
  `state/ledger.jsonl`. Never rotate, truncate or move it: a stop recorded in
  the lost part is no longer in force, and every sandbox whose record was lost
  is replaced at its next work item, `/workspace` included. Back it up and ship
  copies of it. `agentpolicy status` prints which file is in use.
- **One account.** The dispatcher, the reviewer, the collector, `stop` and
  `resume` all write `state/`, so they run as the same account on the sandbox
  host.
- **Stopped sandboxes pile up.** Nothing deletes a finished session's sandbox,
  because its `/workspace` is the session's way to carry on. The collector
  holds one stream open per sandbox that exists, and the gateway allows 1,024
  on a connection. Delete old ones on a schedule, with the command under
  [Run the demo](#run-the-demo) and a filter of your own.
- **Restarting the gateway interrupts everything.** OpenShell's Docker driver
  stops every sandbox when the gateway shuts down, and each worker's
  connection runs through the gateway. A restart also loses the log buffer,
  which the collector records as a gap for every sandbox it was following, and shrink refuses any
  window with a gap in it. To upgrade: stop the poller, wait for workers to go
  idle, restart, then run `make test`, `make check` and `make enforce-check`
  before starting the poller again.
- **An agent can hold shrink up.** It can kill its sandbox's main process. The
  sandbox is replaced under the same name, the collector cannot resume the old
  stream, and that is a gap, so shrink refuses the profile for a window. Shrink
  fails toward keeping access. `--allow-missing-evidence` overrides it once you
  have read the `audit_gap` entries.
- **Shrink does not know how old a grant is.** It counts uses by rule name over
  the window, so a grant added yesterday, or one promote renamed because the
  name was taken, shows no use and is listed for removal. Read the diff.
- **A full disk.** `stop` still halts what is running, and says the stop is not
  recorded. Everything else that writes the ledger fails. Keep `state/` on a
  volume of its own and watch it: allowed requests are logged without a cap,
  and each connection to a host no rule names adds a `gateway_draft` line to
  the ledger without counting toward the breaker.
- **No alerts.** A proposal left for a person, a tripped breaker and a dead
  collector are each a line in a file or a terminal. Watch the ledger for
  `"action": "escalate"`, `"kind": "stop"` and `"kind": "audit_gap"`, and run
  the services under a supervisor that restarts them.
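
A minimal sketch of a watcher for those three markers. It only reads the
ledger and keeps its place as a byte offset, so the file is never rotated or
moved. `new_alerts` and the sample lines are hypothetical, and where you store
the offset and send the alerts is left to you.

```python
import io
import json
from typing import BinaryIO

ALERT_KINDS = {"stop", "audit_gap"}


def new_alerts(ledger: BinaryIO, offset: int) -> tuple[list[dict], int]:
    """Entries worth an alert after `offset`, and the offset to pass next time."""
    found = []
    ledger.seek(offset)
    for raw in ledger:
        if not raw.endswith(b"\n"):
            break  # still being written: read it on the next pass
        offset += len(raw)
        if not raw.strip():
            continue
        entry = json.loads(raw)
        if entry.get("action") == "escalate" or entry.get("kind") in ALERT_KINDS:
            found.append(entry)
    return found, offset


# Stand-in for open("state/ledger.jsonl", "rb"); the last line is incomplete.
sample = io.BytesIO(b'{"action": "approve"}\n{"kind": "stop"}\n{"kind": "audit')
alerts, offset = new_alerts(sample, 0)
print(alerts)  # [{'kind': 'stop'}]
```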

## How it works

| Path | What it is |
|---|---|
| `start.sh` | Host. `make dispatcher` runs it: `../openshell`'s poller and `on-work.sh`, with `ON_WORK_HOOK=dispatcher/hook.sh`. |
| `dispatcher/hook.sh` | The hook: `admit` (the profile from the operator's map, the agent read with the session's token and checked against the profile, refused if stopped), `policy` (a starting policy proved inside the signed ceiling), `verify` (a new or existing sandbox's live policy proved), `start` (a last check for a stop). |
| `policy/base.yaml` | What every sandbox needs: `../openshell/policy.yaml`, with the API's host and port as placeholders. A test holds the two to the same grants. |
| `policy/profiles/<p>/` | One kind of agent: `ceiling.yaml` (person-owned, signed), `policy.yaml` (starting grants), `task.md`. |
| `policy/signers.yaml` | Public keys trusted to sign ceilings. |
| `agents/`, `environments/` | The demo agent, the reviewer, and their environments, as files for `ant apply`. |
| `agentpolicy.yaml` | Settings: review mode, breaker, what each profile admits, the API address sandboxes reach. |
| `src/agentpolicy/` | Prepare, grow, promote, shrink, stop; the environment map; the audit collector; the prover and gateway clients; the Claude reviewer. |
| `scripts/enforce-check.sh` | `make enforce-check`. |
| `sandbox/` | The image: `../openshell`'s, plus OpenShell's policy advisor guide (`openshell-skills/`, Apache-2.0), which tells the agent how to propose a rule. |
| `stack/` | Gateway settings, and the containerized gateway (`stack/openshell/`). |
| `ops/`, `scripts/ops` | The ops container, and running commands in it. |
| `examples/hello-world/` | The demo. |
| `third_party/openshell/proto/` | OpenShell's protocol files (Apache-2.0), from which the gRPC client is generated. |
| `tests/` | Tests, with a stand-in prover; they run `../openshell/on-work.sh` for real against a stub `openshell`. `test_real_prover.py` runs the shipped base and demo ceiling through the real `openshell-prover` when it is on `PATH`, as it is in CI. |

The three credentials of `../openshell` keep their places. Your own
credential creates agents and sessions. The dispatcher never holds it:
`start.sh` drops it. The reviewer service needs it only in `claude` mode or to
send interrupts, as do `stop` and `resume`. The environment key stays on the
sandbox host. Each sandbox's workload holds only its own session's token. Two
more come with this directory. The gateway's client certificate lets its
holder manage every sandbox and approve any rule. The dispatcher, the reviewer
and the collector use it, and with gateway TLS on, the Docker driver hands the
same certificate to each sandbox's supervisor container, which the agent's
container cannot read. The policy owner's signing key belongs on no machine
that runs agents.

## What this does not cover

- **MCP servers, web search and web fetch.** They run on Anthropic's side, so
  neither the ceiling nor your firewall limits them. A session that has any is
  refused at admission unless the profile accepts them. That check runs when a
  work item arrives, on the agent as the API reports it.
- **What an agent does with access it holds.** See
  [What a proof says](#what-a-proof-says).
- **Sub-agents.** They share the session's sandbox, token and policy, and a
  session that coordinates other agents is refused like one with web tools.
  Give different trust levels different sessions and profiles.
- **The session token.** The agent can read its own, and its shell can use the
  base policy's six routes. Four are pinned to its own session. The two work
  item routes are pinned only to the environment, so there it is the API's
  check of the token, not the policy, that keeps it from another session. One
  of the four posts events to its own session. The public docs do not say
  which event types a session token may post, so do not count a permission
  policy such as `always_ask` on a tool that runs in the sandbox as a control
  independent of the agent.
- **Credentials.** OpenShell's credential injection is not wired up here. Do
  not put secrets in a sandbox's environment or files.

[`ARCHITECTURE.md`](ARCHITECTURE.md#what-this-does-not-cover) has the rest. The
security guide's
[Choose where the agent runs](https://platform.claude.com/docs/en/managed-agents/secure-deployment#choose-where-the-agent-runs)
covers what a self-hosted sandbox does and does not contain.

## Status

A reference implementation: a complete, working shape, written to be read and
adapted. What has run, and where:

| What ran | Apple-silicon Mac, Docker Desktop, containerized gateway | Linux x86-64, Docker Engine, same gateway, CLI on the host |
|---|---|---|
| The demo, against the Managed Agents API, in `auto-within-ceiling` mode | An earlier version of this code | Not run |
| The kill switch on live sessions (stop mid-tool, a refused message, resume, the session carrying on in a new sandbox) | An earlier version of this code | Not run |
| Real sandboxes driven with `openshell sandbox exec`: proposals approved, rejected and left for a person with the real prover, the collector, `verify-sandbox`, `stop` | | This code |
| `make enforce-check` | Not run | This code, over plain HTTP: that network intercepts TLS |
| Admission's check of web tools, MCP servers and listed agents | Not run | Tests only, against the SDK's types for the session's resolved agent |
| `claude` review mode | Not run | Tests only. Treat it as experimental. |

The Run phase uses the same dispatcher, prover and collector as the demo, with
`proposals: false`. No demo walks through it yet.

Tested with OpenShell 0.1.2 and its Docker driver only. Before moving to
another release, see "Restarting the gateway" under [Limits](#limits). What is
still open is in [`ARCHITECTURE.md`](ARCHITECTURE.md#open-points).

## Appendix: running the gateway in Docker

Where OpenShell's host binaries cannot run (macOS with endpoint protection, for
example), run them in Docker. This replaces "run `../openshell` first": you
need Docker, `jq`, Python and the `ant` CLI on the machine, and nothing of
OpenShell's.

The gateway runs as a container on Docker Desktop's host network (the Linux
VM's, where OpenShell's per-sandbox supervisors dial it), with mTLS required.
Nothing on the Mac itself can reach that network, so the OpenShell CLI, the
prover, `ant` and agentpolicy run in an ops container beside it:
`scripts/ops <command>` runs any command there, with this repository mounted
at its own path.

```sh
make dev                       # on the machine itself: .venv for `make apply`, and the gRPC client, which the container shares
make ops-image                 # hash-locked packages; PIP_CONF names a mirror, PUBLIC_INDEX=1 allows PyPI
make pki                       # the gateway's CA, server and client certificates, JWT key
make gateway-up                # the gateway on 127.0.0.1:18670 (VM loopback); registers it for the CLI
scripts/ops openshell status   # "Connected", "Authenticated (mTLS transport)"
```

Then put `scripts/ops` in front of each `make` target above, except `make
dev`, `make apply`, `make image`, `make pki` and `make gateway-up`, which run on
the machine itself.

Commands that call the API with your credentials need your `ant auth login`
profile in the container: `OPS_ANT_PROFILE=1` mounts it read-only. Never set
it for the dispatcher, which runs on the environment key alone.

```sh
scripts/ops make test
scripts/ops make keys && scripts/ops make check
make apply && make image
scripts/ops make openshell-settings
scripts/ops make enforce-check
scripts/ops make dispatcher                 # and, in their own terminals:
OPS_ANT_PROFILE=1 scripts/ops make reviewer
scripts/ops make audit
OPS_ANT_PROFILE=1 scripts/ops make demo
```

The ops container runs as root, which `protect_signers: true` refuses. It is
for a laptop, not for production.
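
A rough sketch of why root fails such a check, assuming it asks whether the
current account can change `signers.yaml` or any directory above it. This is
not agentpolicy's own test: `exposed_paths` is hypothetical, and it errs toward
refusing (a sticky directory such as `/tmp` counts as writable).

```python
import os
import tempfile
from pathlib import Path


def exposed_paths(signers: Path) -> list[Path]:
    """The file and each directory above it that this account could change."""
    signers = signers.resolve(strict=True)
    uid = os.geteuid()
    return [
        path for path in (signers, *signers.parents)
        # An owner can give itself write permission, so ownership counts too.
        if os.access(path, os.W_OK) or path.stat().st_uid == uid
    ]


with tempfile.TemporaryDirectory() as tmp:
    demo = Path(tmp, "signers.yaml").resolve()
    demo.touch()
    demo.chmod(0o444)  # read-only, but owned by this account
    exposed = exposed_paths(demo)

print(demo in exposed, demo.parent in exposed)  # True True
```

Directories matter because writing to one is enough to replace the file in it.
Root owns or can write such paths, so the list is not empty for it.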

On Linux the host shares the gateway's network, so the ops container is
optional: with the OpenShell CLI and prover installed on the host, run the
`make` targets as they are, with
`XDG_CONFIG_HOME=$PWD/state/openshell/config` so the CLI and agentpolicy find
the gateway `make gateway-up` registered.

This gateway uses its own ports, compose project and sandbox label, so it can
run beside another OpenShell gateway on the same Docker engine.

## License

MIT, as the rest of this repository; see [`LICENSE`](../../../LICENSE). It
includes NVIDIA OpenShell material that stays under the Apache License 2.0;
see [`NOTICE`](NOTICE).
