Agents on this profile fetch public web pages and summarize them. They should
need only read access, through `curl`, to the sites a task names.
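
A minimal sketch of that access rule. `TASK_SITES`, its hosts,
and `build_fetch_command` are hypothetical names. The sketch illustrates the
intended scope; it is not the profile's policy format or how it is enforced.

```python
from urllib.parse import urlsplit

# Hypothetical allowlist standing in for the sites a task names.
TASK_SITES = {"example.com", "www.example.org"}


def build_fetch_command(url: str) -> list[str]:
    """Hypothetical helper: return a curl command that only reads `url`."""
    parts = urlsplit(url)
    # Web pages only.
    if parts.scheme not in ("http", "https"):
        raise PermissionError(f"scheme not allowed: {parts.scheme!r}")
    if parts.hostname not in TASK_SITES:
        raise PermissionError(f"site not named by the task: {parts.hostname!r}")
    # With no data or method flags, curl sends a GET request.
    return ["curl", "--silent", "--show-error", "--fail", url]


print(" ".join(build_fetch_command("https://example.com/")))
```

The command leaves out `--location`, so `curl` does not follow a redirect from
a named site to a site the task did not name.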
