# OpenShell policy advisor guide

These two files are NVIDIA OpenShell's policy advisor guide, copied unmodified
from
[OpenShell v0.1.2](https://github.com/NVIDIA/OpenShell/tree/v0.1.2/crates/openshell-supervisor-process/src/skills).
They are Copyright (c) 2025-2026 NVIDIA CORPORATION & AFFILIATES and licensed
under the Apache License 2.0 (see `LICENSE` beside this file and `NOTICE` at
the project root).

OpenShell's supervisor normally installs these files at
`/etc/openshell/skills/` itself. Under the 0.1.2 docker driver, however, the
workload runs as non-root with no capabilities and cannot be written to, so the
files never arrive (see `ISSUES.md`). The sandbox image copies them there
instead. If you run a different OpenShell release, replace them with the same
files from that release.
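
A minimal sketch of that replacement step, assuming you have a local checkout
of OpenShell at the release you run and that the release keeps the v0.1.2 path
and file names. The helper `refresh_skills` and its parameters are
hypothetical, not part of OpenShell or this project.

```python
from pathlib import Path

# Location of the guide in v0.1.2; assumed unchanged in other releases.
UPSTREAM_SKILLS = Path("crates/openshell-supervisor-process/src/skills")
# Assumed to be the only files here that do not come from the upstream guide.
LOCAL_ONLY = {"README.md", "LICENSE"}


def refresh_skills(checkout: Path, vendored: Path) -> list[str]:
    """Hypothetical helper: overwrite vendored files with upstream copies.

    Returns the relative paths of the files whose contents changed.
    """
    source = checkout / UPSTREAM_SKILLS
    names = sorted(
        path.relative_to(vendored).as_posix()
        for path in vendored.rglob("*")
        if path.is_file()
    )
    names = [name for name in names if name not in LOCAL_ONLY]

    # Check everything first so a renamed upstream file leaves nothing half-updated.
    missing = [name for name in names if not (source / name).is_file()]
    if missing:
        raise FileNotFoundError(f"not found under {source}: {missing}")

    changed = []
    for name in names:
        upstream = (source / name).read_bytes()
        if upstream != (vendored / name).read_bytes():
            (vendored / name).write_bytes(upstream)
            changed.append(name)
    return changed
```

Pass the checkout root as `checkout` and this directory as `vendored`, keeping
the script itself outside this directory. Against a v0.1.2 checkout, an empty
result confirms the copies here are unmodified. After a change, rebuild the
sandbox image so it picks up the new files.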
