---
name: openshell-policy-advisor
description: Use when an OpenShell sandbox returns policy_denied, mentions policy.local, or needs a narrow network policy proposal.
---

# OpenShell Policy Advisor

When a request fails with `policy_denied` and the user's task still needs that request, do not treat the denial as final. Instead:

1. Read `/etc/openshell/skills/policy_advisor.md`.
2. Inspect the current policy at `http://policy.local/v1/policy/current`.
3. Submit the narrowest proposal that unblocks the request to `http://policy.local/v1/proposals`.
4. Wait for a decision on `/v1/proposals/{chunk_id}/wait?timeout=300`.
5. Retry the request only after the proposal is approved with `policy_reloaded: true`.
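
The inspect, submit, wait, and retry-check steps above can be sketched as follows. This is a minimal sketch, not the OpenShell client. It uses `GET` for the policy and wait endpoints and `POST` for proposals, all on the `policy.local` host. The current policy comes back as YAML, the submit response carries `accepted_chunk_ids`, and the `status` field equals `"approved"` on approval. The names `http_text`, `propose_and_wait`, and `build_proposal` are hypothetical. Check the actual request and response shapes against `/etc/openshell/skills/policy_advisor.md`.

```python
import json
import urllib.parse
import urllib.request

BASE_URL = "http://policy.local"
WAIT_TIMEOUT = 300


def http_text(method, path, body=None):
    """Hypothetical helper: call policy.local and return the response text."""
    data = None if body is None else json.dumps(body).encode("utf-8")
    request = urllib.request.Request(
        BASE_URL + path,
        data=data,
        method=method,
        headers={"Content-Type": "application/json"},
    )
    with urllib.request.urlopen(request) as response:
        return response.read().decode("utf-8")


def propose_and_wait(build_proposal, call=http_text):
    """Hypothetical helper: return True only when a retry is allowed.

    build_proposal receives the current policy as YAML text and returns the
    narrowest proposal body, in the format policy_advisor.md describes.
    """
    # GET for reads, POST for submitting a proposal.
    current = call("GET", "/v1/policy/current")
    submitted = json.loads(call("POST", "/v1/proposals", build_proposal(current)))

    # The submit response carries "accepted_chunk_ids", one ID per accepted operation.
    chunk_ids = submitted["accepted_chunk_ids"]
    if not chunk_ids:
        return False

    for accepted_id in chunk_ids:
        chunk_id = urllib.parse.quote(str(accepted_id), safe="")
        result = json.loads(
            call("GET", f"/v1/proposals/{chunk_id}/wait?timeout={WAIT_TIMEOUT}")
        )

        # Approval is reported as status == "approved".
        # Require both approval and a reloaded policy before retrying.
        approved = result.get("status") == "approved"
        if not (approved and result.get("policy_reloaded") is True):
            return False

    return True
```

The check fails closed: a response that lacks approval, or reports approval without `policy_reloaded: true`, yields `False`, and the original request should not be retried.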
