# OpenShell Policy Advisor

Use this when OpenShell blocks a network request and the response or logs say
`policy_denied`.

## Goal

Draft the smallest policy proposal that allows the user's current task without
giving the sandbox broad new network access. The developer approves or rejects
the proposal; do not try to bypass policy.

## Local API

The sandbox-local policy API is reachable at `http://policy.local`:

- `GET /v1/policy/current`: the current effective policy as YAML.
- `GET /v1/denials?last=10`: the most recent network/L7 denials seen by this
  sandbox (newest first), returned as raw shorthand log lines. Each line
  carries the timestamp, class, severity, action, host/port, binary, policy
  name, and (for denied events) a short reason. Read the lines directly; you
  do not need to parse them into structured fields.
- `POST /v1/proposals`: submit a proposal. The 202 response carries
  `accepted_chunk_ids` (one ID per operation the gateway accepted) and
  `rejection_reasons` (one entry per operation the gateway refused at
  submit time). Together, the two arrays account for every operation you
  sent.
- `GET /v1/proposals/{chunk_id}`: the current state of one proposal chunk,
  returned immediately. Includes `status` (`pending` / `approved` /
  `rejected`), `rejection_reason` (the reviewer's free-form note, set only
  on rejection), and `validation_result` (the gateway prover's verdict on
  this chunk; may be empty).
- `GET /v1/proposals/{chunk_id}/wait?timeout=<seconds>`: block until the
  developer decides on this chunk or the timeout expires. The timeout
  defaults to 60 seconds and is clamped to [1, 300]. On timeout you get
  `status: "pending"` plus `timed_out: true`. On approval the response also
  carries `policy_reloaded: true|false`, indicating whether the local
  sandbox has already loaded a policy containing the approved rule. Use this
  endpoint instead of polling `/v1/proposals/{chunk_id}`.
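
The submit and wait calls can be sketched with the Python standard library.
This is a minimal sketch, assuming both endpoints accept and return JSON and
that `policy.local` is reachable with default `urllib` proxy settings. The
function names and socket timeouts are hypothetical.

```python
import json
import urllib.parse
import urllib.request

BASE_URL = "http://policy.local"


def wait_url(chunk_id, timeout=60):
    """Hypothetical helper: build the /wait URL for one chunk."""
    # Mirror the documented server-side clamp of [1, 300] seconds.
    timeout = max(1, min(300, int(timeout)))
    chunk = urllib.parse.quote(chunk_id, safe="")
    return f"{BASE_URL}/v1/proposals/{chunk}/wait?timeout={timeout}"


def submit_proposal(body):
    """Hypothetical helper: POST a proposal and decode the response."""
    request = urllib.request.Request(
        f"{BASE_URL}/v1/proposals",
        data=json.dumps(body).encode("utf-8"),
        # Assumption: the endpoint expects a JSON content type.
        headers={"Content-Type": "application/json"},
        method="POST",
    )
    # urlopen raises urllib.error.HTTPError on 4xx/5xx responses.
    with urllib.request.urlopen(request, timeout=30) as response:
        return json.load(response)


def wait_for_decision(chunk_id, timeout=300):
    """Hypothetical helper: block on /wait and decode the response."""
    # Assumption: 30 extra seconds keeps the socket open past the server wait.
    url = wait_url(chunk_id, timeout)
    with urllib.request.urlopen(url, timeout=timeout + 30) as response:
        return json.load(response)
```

The socket timeout is longer than the `/wait` timeout so the server, not the
client, ends the wait and can report `timed_out: true`.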

The proposal body takes an `intent_summary` and one or more `addRule`
operations. Each `addRule` carries one complete, narrow `NetworkPolicyRule`.
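
A minimal sketch of that envelope, plus a check that the 202 response accounts
for every operation sent. The helper names are hypothetical, and reusing the
rule's `name` as `ruleName` is an assumption taken from the example under
Proposal shape.

```python
def build_proposal(intent_summary, rules):
    """Hypothetical helper: wrap each rule in its own addRule operation."""
    if not rules:
        raise ValueError("a proposal needs at least one addRule operation")
    return {
        "intent_summary": intent_summary,
        "operations": [
            # Assumption: ruleName matches the inner rule's name.
            {"addRule": {"ruleName": rule["name"], "rule": rule}}
            for rule in rules
        ],
    }


def split_submit_response(proposal, response):
    """Hypothetical helper: return (accepted IDs, refusal reasons)."""
    # Treat a missing or null array as empty.
    accepted = response.get("accepted_chunk_ids") or []
    refused = response.get("rejection_reasons") or []
    if len(accepted) + len(refused) != len(proposal["operations"]):
        raise RuntimeError("response does not account for every operation")
    return accepted, refused
```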

## Workflow

1. Read the denial response body. Use `layer`, `method`, `path`, `host`,
   `port`, `binary`, `rule_missing`, and `detail` as evidence.
2. Fetch the current policy from `/v1/policy/current`.
3. Fetch recent denials from `/v1/denials` if the response body is incomplete.
4. Prefer L7 REST rules for REST APIs. **When auto-approval is enabled,
   proposals against hosts where no credential is in scope can
   auto-approve** (see Auto-approval below). Any new credentialed reach or
   capability change goes to human review by design. L7 is still the
   fastest path through review because the prover can describe the change
   precisely (which method was added on which path).
   When a client can use the explicit proxy but its wire protocol is opaque
   to L7 inspection (`ssh`, `nc`, `git-remote-http`), omit `protocol` and
   retain default TLS handling. Never propose `protocol: tcp` or `tls: skip`:
   those choices bypass application-authority inspection and require an
   administrator to add the rule explicitly.
5. Draft the narrowest rule: exact host, exact port, exact binary when known,
   exact method, and the smallest safe path.
6. Submit the proposal, save `accepted_chunk_ids` from the response, and
   tell the developer what you proposed. If `rejection_reasons` has any
   entries, the gateway refused those operations at submit time, before any
   human review; fix and resubmit them before waiting on the rest.
7. For each accepted `chunk_id`, call
   `GET /v1/proposals/{chunk_id}/wait?timeout=300` and act on the result:
   - `status: "approved"` with `policy_reloaded: true`: retry the
     original denied action. The merged policy is already loaded, so the
     request should succeed. If it still fails with `policy_denied`,
     re-read the denial; your rule may not match the request. If it fails
     for any other reason, report the failure to the user.
   - `status: "approved"` with `policy_reloaded: false`: the approval
     landed, but the local sandbox did not observe the reload within the
     `/wait` window. Re-issue the same `/wait` call once with
     `timeout=30`. If the second response still has
     `policy_reloaded: false`, report it to the user rather than retrying
     blindly; do not loop tightly.
   - `status: "rejected"`: read `rejection_reason` and
     `validation_result`. `rejection_reason` is what the reviewer typed;
     `validation_result` is the prover's verdict, which often explains
     a rejection driven by automated checks. If either has content, address
     the specific feedback and submit a revised proposal. If both are
     empty, draft something materially different or ask the user.
   - `status: "pending"` with `timed_out: true`: call `/wait` again.
   - Any non-2xx response: report it to the user; do not retry the denied
     action without approval.
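
Step 7 can be sketched as a small decision loop. This sketch assumes a
hypothetical `wait(chunk_id, timeout)` callable that returns the decoded
`/wait` response and raises on a non-2xx status. The action names and the
`max_pending_waits` cap are illustrative, not part of the API.

```python
def await_decision(chunk_id, wait, max_pending_waits=12):
    """Hypothetical helper: return (next action, last /wait response).

    Exceptions from `wait` (non-2xx responses) propagate to the caller,
    which should report them instead of retrying the denied action.
    """
    result = {}
    # Assumption: cap pending waits so the loop cannot run forever.
    for _ in range(max_pending_waits):
        result = wait(chunk_id, 300)
        status = result.get("status")
        if status == "approved":
            if not result.get("policy_reloaded"):
                # Exactly one short follow-up wait for the local reload.
                result = wait(chunk_id, 30)
            if result.get("policy_reloaded"):
                return "retry_action", result
            return "ask_user", result
        if status == "rejected":
            if result.get("rejection_reason") or result.get("validation_result"):
                return "revise_proposal", result
            return "redraft_or_ask_user", result
        if status == "pending" and result.get("timed_out"):
            continue
        # Any unexpected shape goes to the user.
        return "ask_user", result
    return "ask_user", result
```

Only one branch returns `retry_action`, so the denied request is never retried
without both an approval and a loaded policy.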

## Proposal shape

A complete proposal with one narrow, REST-inspected rule looks like this:

```json
{
  "intent_summary": "Allow gh to update repository contents in NVIDIA/OpenShell only.",
  "operations": [
    {
      "addRule": {
        "ruleName": "github_api_repo_contents_write",
        "rule": {
          "name": "github_api_repo_contents_write",
          "endpoints": [
            {
              "host": "api.github.com",
              "port": 443,
              "protocol": "rest",
              "enforcement": "enforce",
              "rules": [
                {
                  "allow": {
                    "method": "PUT",
                    "path": "/repos/NVIDIA/OpenShell/contents/**"
                  }
                }
              ]
            }
          ],
          "binaries": [
            {
              "path": "/usr/bin/gh"
            }
          ]
        }
      }
    }
  ]
}
```
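
The inner `rule` object can be derived from the denial fields listed in the
workflow. A minimal sketch, assuming the denial body decodes to a flat dict
and that an endpoint for an L7-opaque client needs only `host` and `port`. The
helper name and the `l7_inspectable` flag are hypothetical.

```python
def rule_from_denial(name, denial, l7_inspectable=True):
    """Hypothetical helper: draft an exact-match rule from one denial."""
    endpoint = {"host": denial["host"], "port": int(denial["port"])}
    if l7_inspectable:
        # Drop any query string; proposal paths must not carry one.
        path = denial["path"].split("?", 1)[0]
        endpoint["protocol"] = "rest"
        endpoint["enforcement"] = "enforce"
        endpoint["rules"] = [
            {"allow": {"method": denial["method"].upper(), "path": path}}
        ]
    # Otherwise `protocol` is omitted and TLS handling keeps its default.
    # Assumption: host and port alone form a valid endpoint in that case.
    return {
        "name": name,
        "endpoints": [endpoint],
        "binaries": [{"path": denial["binary"]}],
    }
```

Starting from the exact denied path keeps the rule narrow; widen it to a glob
such as `/contents/**` only when the task needs it, and check the path for
secret values before submitting.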

## Auto-approval

Auto-approval is opt-in via the `proposal_approval_mode` setting,
managed through the standard settings model. Reviewers set it at the
gateway scope (fleet-wide) with `openshell settings set --global
proposal_approval_mode auto` or at the sandbox scope with `openshell
settings set <name> proposal_approval_mode auto`. The CLI's `openshell
sandbox create --approval-mode auto` is a shorthand that writes the
sandbox-scoped setting at create time. Gateway scope wins when both are
set; the default (no setting) is `"manual"`.

When auto-approval is enabled and the prover reports no findings, the
gateway approves the chunk with actor `system:auto`, and the
`CONFIG:APPROVED` audit event carries `auto=true`, `source=<mode>`,
`prover_delta=empty`, and `resolved_from=<gateway|sandbox>`. The
agent's `/wait` call returns `approved` in about one second. When the
prover reports a finding, or the setting is `"manual"` or unset, the
chunk lands in `pending` for human review.
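
The scope precedence and the approval gate can be sketched together. This is
an illustrative model of the behavior described here, not the gateway's code;
both function names are hypothetical, and `None` is assumed to mean "unset".

```python
def resolve_approval_mode(gateway=None, sandbox=None):
    """Hypothetical helper: return (mode, scope the mode came from)."""
    # Assumption: None represents a setting that is not set.
    if gateway is not None:
        return gateway, "gateway"  # gateway scope wins over sandbox scope
    if sandbox is not None:
        return sandbox, "sandbox"
    return "manual", None  # default when neither scope is set


def initial_status(findings, gateway=None, sandbox=None):
    """Hypothetical helper: status of an accepted chunk before human review."""
    mode, _scope = resolve_approval_mode(gateway, sandbox)
    # Both conditions are required: auto mode and zero prover findings.
    return "approved" if mode == "auto" and not findings else "pending"
```

For example, a sandbox set to `auto` under a gateway set to `manual` still
lands in `pending`.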

The prover answers four formal questions about each proposed change.
Each "yes" produces its own categorical finding, with no severity
grade. Any finding blocks auto-approval.

- **`link_local_reach`**: the proposal grants reach to a link-local IP
  range (`169.254.0.0/16`, `fe80::/10`) or a known metadata hostname
  such as `metadata.google.internal`. Cloud metadata endpoints like
  `169.254.169.254` live here. **Never** propose access to these
  endpoints; they serve credentials regardless of what the sandbox
  itself holds.
- **`l7_bypass_credentialed`**: the proposal lets a binary using a
  wire protocol the L7 proxy cannot inspect (`/usr/bin/git`,
  `/usr/lib/git-core/git-remote-http`, `/usr/bin/ssh`, `/usr/bin/nc`)
  reach a host where a sandbox credential is in scope. L7 rules cannot
  constrain traffic the proxy cannot inspect, so the reviewer must
  decide whether to trust the binary with the credential.
- **`credential_reach_expansion`**: the proposal grants a binary
  credentialed reach to a (host, port) it could not reach before. New
  authenticated reach is a change in stated intent, so the reviewer
  confirms whether the binary should be able to authenticate to the
  host at all.
- **`capability_expansion`**: the proposal adds a new HTTP method on
  a (binary, host, port) that already had credentialed reach. The
  reviewer sees exactly which method was added and decides whether it
  is part of the agent's task. Mutating methods (PUT, POST, PATCH,
  DELETE) are typical sources of this finding.
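
A rough way to anticipate these findings before submitting is a set-based toy
model. It is a sketch, not the prover: it assumes grants reduce to
`(binary, host, port, method)` tuples, ignores paths, globs, and DNS
resolution, and covers only the hostnames and binaries named above. All helper
names are hypothetical.

```python
import ipaddress

# Assumption: these sets hold only the examples named in this document.
METADATA_HOSTS = {"metadata.google.internal"}
OPAQUE_BINARIES = {
    "/usr/bin/git",
    "/usr/lib/git-core/git-remote-http",
    "/usr/bin/ssh",
    "/usr/bin/nc",
}


def is_link_local(host):
    """True for known metadata names and link-local IP literals."""
    if host.lower() in METADATA_HOSTS:
        return True
    try:
        # Covers 169.254.0.0/16 and fe80::/10.
        return ipaddress.ip_address(host).is_link_local
    except ValueError:
        return False  # a hostname; this sketch does not resolve DNS


def predict_findings(grant, existing, credentialed_hosts):
    """Hypothetical helper: guess the findings for one proposed grant."""
    binary, host, port, method = grant
    findings = set()
    if is_link_local(host):
        findings.add("link_local_reach")
    if host in credentialed_hosts:
        if binary in OPAQUE_BINARIES:
            findings.add("l7_bypass_credentialed")
        # Methods this binary may already use on this (host, port).
        known = {m for b, h, p, m in existing if (b, h, p) == (binary, host, port)}
        if not known:
            findings.add("credential_reach_expansion")
        elif method not in known:
            findings.add("capability_expansion")
    return findings
```

Treat the result as a hint for writing `intent_summary`; the gateway's
`validation_result` is the verdict that counts.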

What auto-approves (under `auto` mode):

- Proposals that trigger none of the four findings, such as L7 rules
  against hosts with no credential in scope (public-content fetches
  from CDNs, schema URLs, public API discovery).

If your proposal escalates to human review and you want it to
auto-approve, first check whether the request actually needs a
credentialed binary. A public-content GET often doesn't, and switching
to a host with no credential in scope (or removing the credential
dependency) clears the finding. Credentialed mutations are *supposed*
to escalate: propose the narrow rule and wait for review.

## Refining an earlier auto-suggested rule

When the sandbox observes a denial it cannot scope to L7 (for example, a
binary connecting to a host the proxy hasn't seen at the application layer),
it auto-drafts a broad L4 proposal so the operator has something concrete
to review. These mechanistic drafts are visible to you alongside any other
pending proposals.

If you can improve on a pending mechanistic L4 draft, submit a refined L7
proposal for the same `(host, port, binary)`. The gateway automatically
rejects the mechanistic draft with reason "superseded by chunk X"; no extra
cleanup or `supersedes_chunk_id` is needed. The new submission replaces the
draft because the two overlap structurally.
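
To check that a refined rule targets the same `(host, port, binary)` as the
draft, a minimal sketch follows. The helper names are hypothetical.

```python
def targets(rule):
    """Hypothetical helper: every (host, port, binary) a rule covers."""
    return {
        (endpoint["host"], endpoint["port"], binary["path"])
        for endpoint in rule["endpoints"]
        for binary in rule["binaries"]
    }


def refines(refined, draft_target):
    """Hypothetical helper: L7-scoped and aimed at the draft's target."""
    # Every endpoint in the refined rule needs method/path rules.
    l7_scoped = all(endpoint.get("rules") for endpoint in refined["endpoints"])
    # draft_target is the draft's (host, port, binary) tuple.
    return l7_scoped and draft_target in targets(refined)
```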

## Norms

- Do not propose wildcard hosts such as `**` or `*.com`.
- Do not propose `access: full` to fix a single denied REST request.
- Do not propose access to link-local addresses (`169.254.0.0/16`,
  `fe80::/10`) or known metadata hostnames such as
  `metadata.google.internal`. Cloud-metadata endpoints there can hand out
  the host's credentials.
- Do not propose `protocol: tcp` or `tls: skip`. If the task requires native
  TCP or a raw TLS tunnel, ask an administrator to add that access explicitly.
- Do not include query strings, tokens, credentials, or secret values in
  paths.
- Explain uncertainty in `intent_summary` instead of widening the rule.
- A failed `git` push uses an L4 or protocol-specific path that is separate
  from GitHub REST API access. Propose it separately.
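
The mechanical norms can be checked before submitting. A minimal sketch,
assuming `access` and `tls` are endpoint-level keys like `protocol`; it flags
any wildcard in a host, and `lint_rule` is a hypothetical name.

```python
import ipaddress

# Assumption: only the metadata hostname named in this document.
METADATA_HOSTS = {"metadata.google.internal"}


def _link_local(host):
    """True for known metadata names and link-local IP literals."""
    if host in METADATA_HOSTS:
        return True
    try:
        return ipaddress.ip_address(host).is_link_local
    except ValueError:
        return False  # not an IP literal


def lint_rule(rule):
    """Hypothetical helper: list norm violations found in one rule."""
    problems = []
    for endpoint in rule["endpoints"]:
        host = endpoint["host"].lower()
        if "*" in host:
            problems.append("wildcard host")
        if _link_local(host):
            problems.append("link-local or metadata host")
        # Assumption: `access` and `tls` live on the endpoint object.
        if endpoint.get("access") == "full":
            problems.append("access: full")
        if endpoint.get("protocol") == "tcp":
            problems.append("protocol: tcp")
        if endpoint.get("tls") == "skip":
            problems.append("tls: skip")
        for entry in endpoint.get("rules", []):
            if "?" in entry.get("allow", {}).get("path", ""):
                problems.append("query string in path")
    return problems
```

An empty result does not prove the rule is safe: this check cannot recognize
tokens or secrets embedded in a path, so read each path yourself.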

## Local logs (read-only)

Two local files complement the API and are useful when debugging policy
behavior:

- `/var/log/openshell.YYYY-MM-DD.log`: shorthand log of sandbox activity.
  This is what `/v1/denials` reads from.
- `/var/log/openshell-ocsf.YYYY-MM-DD.log`: full OCSF JSON events, written
  only when the `ocsf_json_enabled` setting is on. Not used by
  `/v1/denials`; useful for SIEM ingestion.
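
A minimal sketch for pulling recent shorthand lines that mention a host. It
assumes the file is appended in time order; the helper names are hypothetical.

```python
from datetime import date
from pathlib import Path


def read_shorthand_log(day, log_dir="/var/log"):
    """Hypothetical helper: one day's log lines, or [] if the file is absent."""
    path = Path(log_dir) / f"openshell.{day.isoformat()}.log"
    if not path.exists():
        return []
    return path.read_text(encoding="utf-8", errors="replace").splitlines()


def recent_mentions(lines, needle, last=10):
    """Hypothetical helper: matching lines, newest first."""
    matches = [line for line in lines if needle.lower() in line.lower()]
    # Assumption: later lines are newer, so reverse before truncating.
    return matches[::-1][:last]
```

For example, `recent_mentions(read_shorthand_log(date(2026, 1, 15)), "api.github.com")` returns
up to ten matching lines, both allowed and denied.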
