# OpenShell protocol definitions

The four protocol definition files in this directory are copied unchanged from
NVIDIA OpenShell at tag `v0.1.2`
(<https://github.com/NVIDIA/OpenShell/tree/v0.1.2/proto>). They are under the
Apache License 2.0, whose text is in `LICENSE` beside this file.

`scripts/gen-proto.sh` generates the Python gRPC client in
`src/cmapolicy/_proto/` from these files. To move to another OpenShell release,
copy that tag's versions of the files into this directory and run the script
again.
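
The copy-and-regenerate step can be sketched as follows. The vendored files sit
in `third_party/openshell/proto/`. This is a minimal sketch, assuming they end
in `.proto` and the new tag keeps them under `proto/` with the same
names. `refresh_protos` and `upgrade` are hypothetical helpers, not
part of this repository.

```python
import shutil
import subprocess
from pathlib import Path


def refresh_protos(upstream: Path, vendored: Path) -> list:
    """Hypothetical helper: overwrite each vendored file with its upstream namesake."""
    # Assumption: vendored files match *.proto and upstream keeps them in proto/.
    names = sorted(p.name for p in vendored.glob("*.proto"))
    missing = [n for n in names if not (upstream / "proto" / n).is_file()]
    if missing:
        # Check before copying, so a missing file leaves the directory untouched.
        raise FileNotFoundError(f"not in the upstream checkout: {missing}")
    for name in names:
        shutil.copyfile(upstream / "proto" / name, vendored / name)
    return names


def upgrade(upstream: Path, project_root: Path) -> list:
    """Hypothetical helper: refresh the vendored files, then regenerate the client."""
    root = project_root.resolve()
    names = refresh_protos(upstream, root / "third_party" / "openshell" / "proto")
    subprocess.run([str(root / "scripts" / "gen-proto.sh")], cwd=root, check=True)
    return names
```

Here `upstream` is a local checkout of the target tag, for example from
`git clone --depth 1 --branch <tag> https://github.com/NVIDIA/OpenShell.git`.
The sketch only refreshes names already present here, so a file that a newer
release adds or renames still has to be copied by hand.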
