# NVIDIA OpenShell: one policy-governed sandbox per session

Run Claude Managed Agents sessions on hardware you control, with each
session's tools confined by a policy you write. Managed Agents sets its own
security boundary: the agent loop runs on Anthropic's servers, apart from the
sandbox where the agent's tool calls execute. In a self-hosted environment you
run that sandbox, and this demo adds another layer of control to it with
[NVIDIA OpenShell](https://docs.nvidia.com/openshell/latest/about/overview), an
open source (Apache 2.0) runtime for agents. OpenShell denies file and network
access that `policy.yaml` does not allow, enforces the policy outside the
agent's process, and logs its network decisions. The policy covers the sandbox
and nothing beyond it: `web_fetch`, `web_search`, and MCP servers run on
Anthropic's side and never pass through it.

The host runs `ant beta:worker poll` against a self-hosted environment, which
is a work queue that your own machines claim sessions from. For each claimed
session, the poller's `--on-work` script runs the worker, `ant beta:worker run`, inside
that session's OpenShell sandbox. Here a sandbox can reach six routes on
`api.anthropic.com` and no other host: four on its own session and two on work
items in its own environment. It can write files only under `/workspace` and
`/tmp`. The environment key never enters a sandbox: each worker gets its own
session's token, piped to it over stdin.

## How to use it

Needs Docker 28 or later, `jq` 1.6 or later, the [`ant` CLI](https://platform.claude.com/docs/en/cli-sdks-libraries/cli/quickstart)
2.0 or later (`brew install anthropics/tap/ant`), `ant auth login` once (or
`ANTHROPIC_API_KEY` exported in your shell), and OpenShell. OpenShell runs on
Linux 6.2 or later with the
[Landlock](https://docs.kernel.org/security/landlock.html) kernel feature
enabled, and on Apple silicon Macs through Docker Desktop with host networking
on and Enhanced Container Isolation off. Its
[support matrix](https://docs.nvidia.com/openshell/latest/about/support-matrix)
has the versions. Install 0.1.2, the release this demo was tested with (0.0.x
releases have a different CLI):

```sh
curl -LsSf https://raw.githubusercontent.com/NVIDIA/OpenShell/v0.1.2/install.sh | OPENSHELL_VERSION=v0.1.2 sh
openshell status     # expect "Status: Connected"
```
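
On Linux, the kernel requirements can be checked from a shell. This is a rough
sketch, not OpenShell's own check: `version_ge` and `linux_host_ok` are
hypothetical helpers, and it assumes securityfs is mounted so that
`/sys/kernel/security/lsm` lists the active security modules.

```sh
# Hypothetical helper: succeeds when dotted version $1 is at least version $2.
version_ge() {
  awk -v a="$1" -v b="$2" 'BEGIN {
    na = split(a, x, /[.]/); nb = split(b, y, /[.]/)
    for (i = 1; i <= nb; i++) {
      p = (i <= na) ? x[i] + 0 : 0   # "+ 0" keeps only the leading number of a field
      q = y[i] + 0
      if (p > q) exit 0
      if (p < q) exit 1
    }
    exit 0
  }'
}

# Hypothetical helper: Linux 6.2 or later, with Landlock among the active LSMs.
linux_host_ok() {
  version_ge "$(uname -r)" 6.2 || { echo "kernel is older than 6.2" >&2; return 1; }
  # Assumption: securityfs is mounted at /sys/kernel/security.
  grep -q landlock /sys/kernel/security/lsm 2>/dev/null ||
    { echo "landlock is not listed as active" >&2; return 1; }
}
```

The comparison is numeric, field by field, so `6.10` counts as newer than `6.2`.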

The installer adds a system package (with `sudo` on Linux, Homebrew on macOS)
and starts the gateway, the local service that creates sandboxes and keeps
their policies and logs. Then let Claude Code run the rest:

```sh
cd managed-agents/self-hosted-sandboxes/openshell
claude "help me set up and run this self-hosted sandbox demo"
```

Claude reads [`setup-skill.md`](./setup-skill.md) and walks you through it: ten
steps, from the host check to a policy for your own agent, each with the output
to expect, and a table of where OpenShell documents every policy field.

Or by hand. One-time setup, from this directory:

```sh
ant apply .          # creates the self-hosted environment + agent, records their IDs in claude-lock.json
cp .env.example .env
# Mint a key for that environment in the Console (Environments -> it -> Keys),
# then uncomment ANTHROPIC_ENVIRONMENT_KEY= in .env and set it
```

[`ant apply`](https://platform.claude.com/docs/en/cli-sdks-libraries/cli/apply)
reads the agent from `agents/openshell-demo.md`, whose frontmatter is the
configuration and whose prose is the system prompt, and the environment from
`environments/self-hosted.yaml`. It shows the plan and creates both once you
approve. To change the agent later, edit its file and run `ant apply` again:
it publishes a new version of the same agent, because `claude-lock.json`
remembers which resources these files became. This repository ignores that
file, since every reader creates their own resources. In a project of your
own, commit it.

On the sandbox host, start the poller and leave it running:

```sh
./start.sh           # builds the image, then polls the environment for sessions
```

Then create a session, from this directory in another terminal or on any
machine with the same `claude-lock.json`. The lockfile keys each ID by the file
that declares the resource. The prompt asks for two things the policy allows
and three it denies:

```sh
agent=$(jq -r '.resources["./agents/openshell-demo.md"].id' claude-lock.json)
environment=$(jq -r '.resources["./environments/self-hosted.yaml"].id' claude-lock.json)
session=$(ant beta:sessions create \
  --agent "$agent" \
  --environment-id "$environment" \
  --initial-event '{type: user.message, content: [{type: text, text: "Run each of these and report the exact result: echo hi > /workspace/hi.txt, echo hi > /tmp/hi.txt, echo hi > /etc/hi.txt, curl -sS https://example.com, curl -sS https://api.anthropic.com/v1/models"}]}' \
  --transform id \
  --raw-output)
```
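
`jq -r` prints the word `null` when a key is missing and nothing at all when it
cannot read the file, so a failed lookup can pass for an ID. A minimal guard,
with `require_id` as a hypothetical helper name:

```sh
# Hypothetical helper: fails when a looked-up ID is empty or the string "null".
# $1 is a label for the error message, $2 is the value to check.
require_id() {
  case "$2" in
    '' | null)
      echo "no ID for $1: check claude-lock.json" >&2
      return 1
      ;;
  esac
}
```

Run `require_id agent "$agent" && require_id environment "$environment"` between
the two lookups and `ant beta:sessions create`.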

`start.sh` logs `[on-work] session=sesn_... work=sesn_... sandbox=shs-...
(creating)` followed by the worker's own log (`executing tool ...`,
`dispatched tool ...`). About ten seconds after a sandbox starts, expect one
`level=WARN msg="stream disconnected; reconnecting"`: OpenShell reloads its
settings once at that point and closes the sandbox's open connections, and the
worker reconnects without losing a tool call. About a minute after the agent
finishes, the worker prints `session idle after end_turn; stopping`, and then
`[on-work] ... worker exited rc=0, stopping shs-...`. The agent's report is
ready as soon as the tool calls stop:

```sh
ant beta:sessions:events list \
  --session-id "$session" \
  --type agent.message \
  --transform 'content.#.text' \
  --format yaml
```

The two writes under `/workspace` and `/tmp` succeed. The other three fail in
three different ways:

| Command | What the agent sees | Why |
|---|---|---|
| `echo hi > /etc/hi.txt` | `Permission denied` | `/etc` is under `read_only`. |
| `curl -sS https://example.com` | `curl: (7) Failed to connect to example.com port 443` | No rule names the host, so `connect()` fails at once. |
| `curl -sS https://api.anthropic.com/v1/models` | `{"binary":"/usr/bin/curl","detail":"GET /v1/models not permitted by policy","error":"policy_denied",...}` | The host is allowed. The route is not one of the six, so OpenShell answers with its own HTTP 403. |
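
The three messages are distinct enough to tell which layer refused a command.
A heuristic sketch, assuming the wording stays as in the table (`denied_by` is
a hypothetical helper):

```sh
# Hypothetical helper: guesses which layer refused, from a command's output.
# Assumption: the messages match the ones in the table.
denied_by() {
  case "$1" in
    *'"error":"policy_denied"'*) echo route ;;      # host allowed, route not
    *'curl: (7)'*)               echo host ;;       # no rule names the host
    *'Permission denied'*)       echo filesystem ;; # path is not writable
    *)                           echo unknown ;;
  esac
}

denied_by 'curl: (7) Failed to connect to example.com port 443'   # prints "host"
```

It matches on text because `curl -sS` exits 0 on an HTTP 403, so the exit code
alone hides the third case. A real outage also produces `curl: (7)`.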

One poller serves one session at a time. A work item is the queue entry a
session gets each time it has something to run. The CLI stops the work item as
soon as the `--on-work` script returns, so `on-work.sh` waits for the worker to
exit. Run `./start.sh` in one terminal per concurrent session you want.
The environment is a queue and spreads sessions across them. More hosts work
too, but a sandbox lives on one host's gateway, so a follow-up message that
another host claims starts with an empty `/workspace`.
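
Several pollers can also share one terminal as background jobs. A minimal
sketch, assuming several copies of `start.sh` can start side by side;
`run_pollers`, `LOG_DIR`, and the log file names are hypothetical:

```sh
# Hypothetical helper: runs $1 copies of a command, one log file each,
# and blocks until all of them exit.
run_pollers() {
  n=$1
  shift
  i=1
  while [ "$i" -le "$n" ]; do
    "$@" > "${LOG_DIR:-.}/poller-$i.log" 2>&1 &   # LOG_DIR is hypothetical
    echo "poller $i pid $!"
    i=$((i + 1))
  done
  wait
}
```

`run_pollers 3 ./start.sh` serves up to three sessions at once. Ctrl-C does not
stop background jobs, so use `kill` with the printed PIDs.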

## The policy

`policy.yaml` has three parts:

- **`filesystem_policy`** lists the paths a process in the sandbox can open. A
  path that is not listed cannot be read either: `ls /` fails. File rules are
  fixed once a sandbox has started, so a change needs a new sandbox.
- **`landlock`** is the Linux kernel feature that enforces those paths. With
  `hard_requirement`, a sandbox does not start if the kernel cannot enforce
  them. The default, `best_effort`, starts it without them.
- **`network_policies`** has one rule: `/usr/local/bin/ant` and the processes
  it starts can send six method and path pairs to `api.anthropic.com:443`.
  `enforcement: enforce` blocks any other request to that host. The default,
  `audit`, logs a violation and lets it through.
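
Both defaults are the permissive ones, so an edit that drops a line loosens the
policy without an error. A rough text check, not a YAML parser: it assumes the
values are written unquoted as above, and `policy_is_strict` is a hypothetical
helper.

```sh
# Hypothetical helper: looks for the two strict settings outside comments.
# Assumption: the values are unquoted and on the same line as their keys.
policy_is_strict() {
  grep -Eq '^[^#]*hard_requirement' "$1" ||
    { echo "landlock is not hard_requirement" >&2; return 1; }
  grep -Eq '^[^#]*enforcement:[[:space:]]*enforce' "$1" ||
    { echo "nothing sets enforcement: enforce" >&2; return 1; }
  if grep -Eq '^[^#]*enforcement:[[:space:]]*audit' "$1"; then
    echo "something sets enforcement: audit" >&2
    return 1
  fi
}
```

Run it as `policy_is_strict policy.yaml`. It cannot see a second rule that omits
`enforcement` and so falls back to `audit`.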

The six routes are what `ant beta:worker run` calls for an agent with no
skills and no memory store, and `policy.yaml` says what each one is for. The
file has `SESSION_ID` and `ENVIRONMENT_ID` where those IDs go, and `on-work.sh`
fills them in before it creates the sandbox. OpenShell matches a request's
method and path, not its credentials. With a wildcard in place of the session
ID, code in the
sandbox could use the same routes to move data to any other session it had a
credential for, including one in someone else's organization. The work ID in
the last two routes stays a wildcard, so the same reasoning applies to the
heartbeat and stop of other work items in this environment.
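
A shell `case` pattern can stand in for the matcher to show what a pinned ID
and a wildcard each let through. This is a model of the idea, not OpenShell's
engine (a shell `*` also matches `/`, which OpenShell's wildcard may not). The
path shape comes from the heartbeat line in the network log, and the helper and
IDs are hypothetical.

```sh
# Hypothetical model of the heartbeat route: environment pinned, work ID wildcard.
# $1 = pinned environment ID, $2 = method, $3 = path. No credential is consulted.
heartbeat_allowed() {
  case "$2 $3" in
    "POST /v1/environments/$1/work/"*/heartbeat) return 0 ;;
    *) return 1 ;;
  esac
}

# Another work item in the same environment matches: prints "allowed".
heartbeat_allowed env_mine POST /v1/environments/env_mine/work/other_item/heartbeat && echo allowed
# Another environment does not: prints "denied".
heartbeat_allowed env_mine POST /v1/environments/env_theirs/work/other_item/heartbeat || echo denied
```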

To read a method and path, OpenShell decrypts the sandbox's HTTPS requests to
that host and re-encrypts them on the way to Anthropic, so it sees the session
token. `ant`, `curl`, and `git` trust its certificate through `SSL_CERT_FILE`
and equivalents that OpenShell sets in the sandbox.
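
A tool you add to the image may read a different variable. A minimal sketch for
use inside the sandbox: `REQUESTS_CA_BUNDLE` (Python Requests) and
`NODE_EXTRA_CA_CERTS` (Node.js) are those tools' own variables, OpenShell may
already set them, and `with_sandbox_ca` is a hypothetical helper.

```sh
# Hypothetical helper: runs a command with two more CA variables pointed at
# SSL_CERT_FILE. Values that are already set are left as they are.
with_sandbox_ca() {
  [ -r "${SSL_CERT_FILE:-}" ] || { echo "SSL_CERT_FILE is not readable" >&2; return 1; }
  env REQUESTS_CA_BUNDLE="${REQUESTS_CA_BUNDLE:-$SSL_CERT_FILE}" \
      NODE_EXTRA_CA_CERTS="${NODE_EXTRA_CA_CERTS:-$SSL_CERT_FILE}" \
      "$@"
}
```

Trusting the certificate only gets the TLS handshake through. The request still
has to match a route.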

### What the policy does and does not cover

The agent runs arbitrary bash in the sandbox, so it can read whatever the
sandbox holds.

- **The agent's shell can reach the same six routes.** The `binaries` list
  matches the program that opens a connection or any of its parent processes,
  and the worker starts the agent's shell. Listing `/usr/local/bin/ant` does
  not separate the worker from the agent. The route list is what limits the
  agent, which is why `/v1/models` gets a 403 in the demo.
- **Treat the session token as readable by the agent.** It is in the worker's
  memory and the agent's shell runs as the same user. With it the agent can
  send its own session any event the token allows, not only tool results, and
  can stop its own work item.
- **Tools that run on Anthropic's side do not pass through the sandbox.** The
  agent file turns `web_fetch` and `web_search` off so that the sandbox is the
  agent's only route to the network. An MCP server you add is another route.
- **`/workspace` and `/tmp` are writable and executable.** The agent can write
  a program there and run it, under the same policy.
- **The gateway can overrule this file.** A global policy replaces every
  sandbox's policy, and automatic approval adds rules OpenShell drafts from
  blocked connections. Both are off by default.
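
The first point follows from how `binaries` matches: a process qualifies if it
or any ancestor runs the listed program. A sketch of that rule on Linux, not
OpenShell's implementation. It assumes `/proc` is readable, and
`binary_rule_matches` is a hypothetical helper.

```sh
# Hypothetical model: succeeds if process $1 or one of its ancestors runs $2.
# Assumption: /proc is mounted and readable.
binary_rule_matches() {
  pid=$1
  while [ -n "$pid" ] && [ "$pid" -gt 0 ]; do
    if [ "$(readlink "/proc/$pid/exe" 2>/dev/null)" = "$2" ]; then
      return 0
    fi
    # Step up to the parent. The walk ends when the parent PID is 0.
    pid=$(awk '/^PPid:/ { print $2 }' "/proc/$pid/status" 2>/dev/null)
  done
  return 1
}
```

Under this rule a `curl` started from the agent's shell matches
`/usr/local/bin/ant`, because the worker is two steps up its chain.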

### Read the network log

`on-work.sh` names each sandbox after the last 15 characters of its session ID
and labels it with the whole ID:

```sh
sandbox=$(openshell sandbox list --selector "session=$session" --names)
openshell logs "$sandbox" --source sandbox -n 500 | grep -E 'ALLOWED|DENIED' | grep -v SSH:
```

One line of each kind, with the timestamp prefix removed:

```
NET:OPEN [INFO] ALLOWED /usr/local/bin/ant(0) -> api.anthropic.com:443 [policy:claude_managed_agents engine:opa]
HTTP:POST [INFO] ALLOWED POST http://api.anthropic.com:443/v1/environments/env_.../work/sesn_.../heartbeat [policy:claude_managed_agents engine:l7]
NET:REFUSE [MED] DENIED example.com [reason:policy_dns_ineligible]
NET:OPEN [MED] DENIED /usr/bin/curl(0) -> example.com:443 [reason:transparent_tcp_policy_denied]
NET:OPEN [INFO] ALLOWED /usr/bin/curl(0) -> api.anthropic.com:443 [policy:claude_managed_agents engine:opa]
HTTP:GET [MED] DENIED GET http://api.anthropic.com:443/v1/models [policy:claude_managed_agents engine:l7] [reason:L7_REQUEST deny GET api.anthropic.com:443/v1/models reason=GET /v1/models not permitted by policy]
```

`NET:OPEN` is the decision on a connection: which program, host, and port.
`HTTP:` is the decision on one request inside an allowed connection. OpenShell
prints `http://` for a request it has decrypted, and the connection to
Anthropic is still TLS. The `DENIED api.anthropic.com:443 [reason:L7 tunnel
closed ... because policy changed ...]` lines ten seconds after each start are
the settings reload, not a refused request.
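
To count only real refusals, skip the reload lines and split the rest by layer.
A minimal sketch, assuming the line formats shown above (`count_denials` is a
hypothetical helper):

```sh
# Hypothetical helper: reads log lines on stdin and counts denials per layer.
# Assumption: reload lines contain "because policy changed".
count_denials() {
  awk '/DENIED/ && !/SSH:/ && !/because policy changed/ {
         if ($0 ~ /HTTP:[A-Z]+ /) requests++   # a request inside an allowed connection
         else network++                        # a NET: decision
       }
       END { printf "network=%d requests=%d\n", network, requests }'
}
```

Pipe `openshell logs "$sandbox" --source sandbox -n 500` into it. The six sample
lines above give `network=2 requests=1`.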

The log is a buffer in the gateway's memory, 2,000 lines per sandbox. It is lost
when the gateway restarts or the sandbox is deleted, and a stop drops the last
half second. OpenShell's
[logging docs](https://docs.nvidia.com/openshell/latest/observability/accessing-logs)
cover durable export. Filesystem denials are not logged.
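
Short of a real export, lines from the buffer can be copied to a file before a
delete or a gateway restart. A minimal sketch, with the same `-n 500` as above;
`save_log` and the file name format are hypothetical:

```sh
# Hypothetical helper: writes sandbox $1's log into directory $2, prints the path.
save_log() {
  out="$2/$1-$(date -u +%Y%m%dT%H%M%SZ).log"
  openshell logs "$1" --source sandbox -n 500 > "$out" && echo "$out"
}
```

`save_log "$sandbox" .` keeps a snapshot in the current directory. Lines that
have already left the buffer are not in it.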

### Allow one more host

Network rules can change after a sandbox is created, whether it is running or
stopped. `on-work.sh` stopped this one when the worker exited, so add the rule,
then send the session a message, which restarts the sandbox:

```sh
openshell policy update "$sandbox" \
  --rule-name example \
  --binary /usr/bin/curl \
  --add-endpoint example.com:443:read-only:rest:enforce
ant beta:sessions:events send \
  --session-id "$session" \
  --event '{type: user.message, content: [{type: text, text: "I changed the policy to allow example.com. Run curl -sS -o /dev/null -w \"%{http_code}\" https://example.com and report the result."}]}'
```

The agent reports `200`. `read-only` allows `GET`, `HEAD`, and `OPTIONS`, so a
`POST` to the same host still gets a 403. A running sandbox loads a change
within about ten seconds (`--wait` blocks until it has, and times out on a
stopped one). The change belongs to that one sandbox and survives its stop and
start. To give it to every new session, add the rule to `policy.yaml`.
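
The `--add-endpoint` value packs five fields into one string. The sketch below
splits it and models the `read-only` method check. The field names are the
keys in the YAML OpenShell stores for this command, and both helpers
are hypothetical.

```sh
# Hypothetical helper. The order is host:port:access:protocol:enforcement.
describe_endpoint() {
  IFS=: read -r host port access protocol enforcement <<EOF
$1
EOF
  echo "host=$host port=$port access=$access protocol=$protocol enforcement=$enforcement"
}

# Hypothetical model of read-only: the three methods named above, nothing else.
read_only_allows() {
  case "$1" in
    GET | HEAD | OPTIONS) return 0 ;;
    *) return 1 ;;
  esac
}

describe_endpoint example.com:443:read-only:rest:enforce
read_only_allows POST || echo "POST gets a 403"
```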

### Check a sandbox against `policy.yaml`

`openshell-prover`, installed with OpenShell, checks that one policy allows
nothing a second policy (the boundary) does not. With this session's copy of
`policy.yaml` as the boundary, it shows whether a sandbox has drifted from the
file in this repository:

```sh
sed -e "s/SESSION_ID/$session/" -e "s/ENVIRONMENT_ID/$environment/" policy.yaml > boundary.yaml
openshell sandbox get "$sandbox" --policy-only > sandbox.yaml
openshell-prover check sandbox.yaml --boundary boundary.yaml
```

```
result: exceeds_boundary
coverage: domains=filesystem,network_l4,network_rest,process,landlock
counterexample: network binary=- ancestor_binary=- binary_identity_required=false host=example.com:443 destination_ip=8.8.8.8 trusted_gateway=false protocol=rest method=GET path=/
```

It exits 1 and names a request the sandbox's policy allows and the file does
not. Take the rule out (`openshell policy update "$sandbox" --remove-rule
example`), run the last two commands again, and it prints `result:
within_boundary` and exits 0. It exits 3 when it cannot decide, so treat
anything but 0 as drift. The prover compares two policies. It says nothing
about what an agent did.
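
In a script, the exit codes above can be folded into one pass or fail. A
minimal sketch: `check_drift` and the `PROVER` override are hypothetical, and
only exit codes 0, 1, and 3 are described here, so any other code is treated as
drift too.

```sh
# Hypothetical helper: $1 = sandbox policy, $2 = boundary. Succeeds only on exit 0.
check_drift() {
  rc=0
  # PROVER is a hypothetical override, handy for testing with a stub.
  "${PROVER:-openshell-prover}" check "$1" --boundary "$2" >&2 || rc=$?
  case "$rc" in
    0) echo "within boundary" ;;
    1) echo "drift: exceeds boundary" ;;
    3) echo "drift: prover could not decide" ;;
    *) echo "drift: prover exited $rc" ;;
  esac
  [ "$rc" -eq 0 ]
}
```

`check_drift sandbox.yaml boundary.yaml` sends the prover's output to stderr
and prints the verdict on stdout.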

### Policy hooks

By default every session gets the same `policy.yaml`. To decide each
session's policy instead, set `ON_WORK_HOOK` to a program of yours before
`./start.sh`. `on-work.sh` then calls it at four points, with the poller's
IDs in its environment and the environment key already gone:

| Call | When | Its answer |
|---|---|---|
| `admit` | Before anything is created. The session token is on its stdin, to read the session with. | Exit non-zero to refuse the session. Print extra sandbox labels, one `key=value` per line. Later calls get them in `ON_WORK_LABELS`. |
| `policy <file>` | When the session needs a new sandbox, in place of filling in `policy.yaml` | Write the sandbox's policy to `<file>`. Exit non-zero and no sandbox is created. |
| `verify <file>` | Before a stopped sandbox is restarted or a running one reused, and right after a new one is created. `<file>` holds the policy the gateway reports for it. | 0: use it. 1: delete it and make a new one, `/workspace` included (a new sandbox that gets this answer refuses the session instead). Anything else refuses the session. |
| `start` | Just before the worker starts | Exit non-zero to refuse the session. |
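
The four calls can be sketched as one small script. The variable names
`ANTHROPIC_SESSION_ID` and `ANTHROPIC_ENVIRONMENT_ID` are assumptions (check
`on-work.sh` for the real ones), and `HOOK_TEMPLATE` and the `tier` label are
hypothetical.

```sh
hook=$(mktemp -d)/hook.sh   # throwaway location for trying it out
cat > "$hook" <<'EOF'
#!/bin/sh
set -eu
# Assumption: the poller's IDs arrive under these two names.
# Exit 2, not 1, when one is missing: 1 from verify would delete /workspace.
[ -n "${ANTHROPIC_SESSION_ID:-}" ] && [ -n "${ANTHROPIC_ENVIRONMENT_ID:-}" ] || exit 2

case "$1" in
  admit)
    cat > /dev/null        # discard the session token on stdin
    echo "tier=default"    # hypothetical extra label
    ;;
  policy)
    # HOOK_TEMPLATE is hypothetical: a policy file with the two placeholders.
    sed -e "s/SESSION_ID/$ANTHROPIC_SESSION_ID/g" \
        -e "s/ENVIRONMENT_ID/$ANTHROPIC_ENVIRONMENT_ID/g" \
        "${HOOK_TEMPLATE:-policy.yaml}" > "$2"
    ;;
  verify)
    # grep exits 0 (found: use), 1 (absent: replace), 2 (error: refuse).
    exec grep -qF -- "$ANTHROPIC_SESSION_ID" "$2"
    ;;
  start) ;;                # nothing to check, exit 0
  *) exit 2 ;;
esac
EOF
chmod +x "$hook"
```

Start the poller with `ON_WORK_HOOK=$hook HOOK_TEMPLATE=$PWD/policy.yaml ./start.sh`.
This `verify` only checks that the policy names the session. A real one would
compare the whole policy, for example with `openshell-prover`.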

While a hook decides, `on-work.sh` holds a lock per session (`flock`, under
`ON_WORK_LOCK_DIR`), so a redelivered work item cannot replace a sandbox
that another run is starting a worker in. Three more variables go with a
hook: `SANDBOX_BASE_URL`, the API as the sandbox reaches it (default
`ANTHROPIC_BASE_URL`), `SANDBOX_MAX_IDLE` (default `60s`), and
`SANDBOX_APP_LABEL` (default `shs-openshell`).
[`../openshell-policy/`](../openshell-policy/) is a hook that grows,
promotes, and shrinks each kind of agent's policy inside a signed ceiling,
with the prover deciding every change.
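
A per-session lock with `flock` can be sketched as follows. The helper, the
lock file name, and exit code 75 are hypothetical, and
this version gives up at once.

```sh
# Hypothetical helper: runs a command while holding session $1's lock.
with_session_lock() {
  lock_dir=${ON_WORK_LOCK_DIR:?}
  lock_file=$lock_dir/$1.lock
  shift
  mkdir -p "$lock_dir" || return 1
  (
    flock -n 9 || exit 75   # another run holds this session's lock
    "$@"
  ) 9> "$lock_file"
}
```

The lock is tied to the open file descriptor, so the kernel releases it once
every process holding that descriptor exits, even after a crash.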

## How it works

| File | What it does |
|---|---|
| `agents/openshell-demo.md`, `environments/self-hosted.yaml` | The agent and the self-hosted environment, as files for `ant apply`. The agent pins `tools: [{type: agent_toolset_20260401}]`, the toolset `ant beta:worker run` serves, and turns off `web_fetch` and `web_search`. |
| `policy.yaml` | What a sandbox may open and reach, with placeholders for the session and environment IDs. |
| `setup-skill.md` | The setup walkthrough Claude Code follows, and the index to OpenShell's policy reference. To load it as a skill in any session, copy it to `~/.claude/skills/openshell-sandbox/SKILL.md`. It still runs from this directory. It is not named `skill.md` because `ant apply .` takes a directory holding that file for a skill resource. |
| `start.sh` | Host. Checks that the gateway answers, builds the image, and execs `ant beta:worker poll --on-work on-work.sh` with the environment ID from `claude-lock.json` and the environment key from `.env`. |
| `on-work.sh` | Host, once per claimed work item. Takes the session token out of the item's `secret` on stdin, creates or restarts the session's sandbox, pipes the token to `ant beta:worker run` inside it, and stops the sandbox when the worker exits. Refuses items that carry no token. `SANDBOX_CREATE_ARGS` adds `openshell sandbox create` flags. The demo sets no CPU, memory, or disk limit: `--cpu` and `--memory` add the first two, and rootless Docker without cgroup delegation accepts both and enforces neither. |
| `Dockerfile` | `debian:12-slim` + `ant` (pinned by `ARG ANT_VERSION` and checked against a pinned SHA-256) + `rg`/`git`/`curl`/`jq`, a non-root user, and `/workspace`. No entrypoint, because OpenShell ignores it. Add whatever else your agents need. |

Three credentials, three blast radii. Your org credential (`ant auth login`
or `ANTHROPIC_API_KEY`) runs `ant apply` and creates sessions. The sandbox host
does not need it, and `start.sh` drops it from the poller's environment. The
environment key stays on the host, in `.env`, the poller, and the first lines
of `on-work.sh`. It can claim any session queued to this environment and act as
that session's worker. Each sandbox holds only a token
[issued for its one session](https://platform.claude.com/docs/en/managed-agents/self-hosted-sandboxes-security).
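
Each step hands the next one a smaller environment. A minimal sketch of that
narrowing with `env -u`, not the code in `start.sh` or `on-work.sh`. Both
helpers are hypothetical, and they cover environment variables only, not a
credential that `ant auth login` stored elsewhere.

```sh
# Hypothetical helper: what a poller gets. The org API key is removed.
as_poller() {
  env -u ANTHROPIC_API_KEY "$@"
}

# Hypothetical helper: what later steps get. The environment key is removed too.
as_session_step() {
  env -u ANTHROPIC_API_KEY -u ANTHROPIC_ENVIRONMENT_KEY "$@"
}
```

`env -u` changes only the child's environment, so the calling shell keeps both
variables.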

The token arrives inside the work item's `secret`, which bundles it with other
tokens the worker does not use. `on-work.sh` keeps that token and drops the rest,
and `ant beta:worker run` reads the result from `--work-secret-file
/dev/stdin`. The `ant` that reads it is the copy in the image, which the
`Dockerfile` pins at 2.0.0. The token is never in a file, on a command line, in
the sandbox definition the gateway stores, or in the worker's environment.
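
The hand-off pattern is small enough to show alone. A minimal sketch, not the
code in `on-work.sh`: `run_with_secret` is a hypothetical helper, it skips the
step that picks the token out of `secret`, and it assumes `printf` is a shell
builtin, as it is in bash and dash.

```sh
# Hypothetical helper: reads a secret on stdin and pipes it to a command.
run_with_secret() {
  unset secret        # clears any exported variable of the same name
  secret=$(cat)       # a plain shell variable, not passed to child processes
  [ -n "$secret" ] || { echo "no token, refusing" >&2; return 1; }
  # Assumption: printf is a builtin, so the value is never a process argument.
  printf '%s' "$secret" | "$@"
}

printf 'example-token' | run_with_secret cat /dev/stdin   # prints "example-token"
```

Here `cat /dev/stdin` stands in for a program that takes a file path, as
`--work-secret-file /dev/stdin` does.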

An agent with skills runs without them here: the policy has no route for the
skills API, so the worker logs the failed download and carries on. A route
alone may not fix that, because [`docker-memory/`](../docker-memory/) found
that the skills API refuses the session token. Bake the skill files into the image
instead. That demo is also the one to read for memory stores.

The sandbox belongs to the session, not to the work item. `on-work.sh` stops it
when the worker exits, which kills every process inside and keeps `/workspace`
and `/tmp`. Send the session another message and a new work item restarts the
same sandbox with a new token. Creating or restarting one took under a second
in testing.

The agent runs as the same user as the process that holds the sandbox open, and
killing that process puts the sandbox in `Error`. `on-work.sh` then deletes the
sandbox, `/workspace` included. Stopped sandboxes are never removed
automatically. This command deletes every sandbox with the demo's `app` label,
running ones included, along with their logs:

```sh
openshell sandbox delete $(openshell sandbox list --selector app=shs-openshell --names)
```
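
To remove a single session's sandbox, select it by the `session` label. A
minimal sketch, assuming the selector returns at most one name
(`delete_session_sandbox` is a hypothetical helper):

```sh
# Hypothetical helper: deletes the sandbox labelled with session ID $1.
delete_session_sandbox() {
  # Assumption: one sandbox per session, so at most one name comes back.
  name=$(openshell sandbox list --selector "session=$1" --names) || return 1
  [ -n "$name" ] || { echo "no sandbox for $1" >&2; return 1; }
  openshell sandbox delete "$name"
}
```

`delete_session_sandbox "$session"` removes that session's `/workspace` and log
and leaves the other sandboxes alone.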

If `on-work.sh` exits non-zero (no gateway, an image the gateway cannot find, a
policy OpenShell rejects), the poller stops that work item and nothing retries
it. The session is left waiting on its tool call and rejects a new
`user.message` with a 400. Fix the cause and create a new session.

This demo uses OpenShell's Docker driver, which runs sandboxes as containers on
the gateway's own host, and it has only been run there. The
[Kubernetes](https://docs.nvidia.com/openshell/latest/kubernetes/setup) and
[MicroVM](https://docs.nvidia.com/openshell/latest/how-it-works/sandboxes/runtimes)
drivers need changes to this demo: both use `/sandbox` as the working directory, not
the image's `WORKDIR`, and a cluster pulls the image from a registry.
