---
name: openshell-sandbox
description: Set up NVIDIA OpenShell as the self-hosted sandbox for Claude Managed Agents, step by step. Covers the host check, installing OpenShell, creating the agent and environment, running a first session, confirming the policy held, and changing policy.yaml for your own agent. Use when someone asks to set up, run, adapt, or debug this quickstart, or asks where the OpenShell policy reference is.
---

# Setup walkthrough: NVIDIA OpenShell as a sandbox for Claude Managed Agents

Walk the user through these steps in order, from this directory. Each step
says what to run, what a healthy result looks like, and what to do when the
result differs. Finish a step before you start the next.
[`README.md`](./README.md) has the design and [`../CLAUDE.md`](../CLAUDE.md)
has the full debugging table.

## Ground rules

- **Never print the environment key or a session token.** Ask the user to
  paste the key into `.env` themselves.
- **Ask before you install anything.** The OpenShell installer adds a system
  package and starts a service.
- **Do not loosen the policy to make an error go away.** Three of the five
  commands in step 6 are supposed to fail. Keep `enforcement: enforce` and
  `compatibility: hard_requirement`: the defaults for both let violations
  through.
- **Shell variables do not outlive a shell.** Steps 6 to 8 share `$session`,
  `$environment`, and `$sandbox`. A person runs those steps in one terminal, so
  the variables persist. If you are Claude Code, each command runs in a new
  shell, so start every command that uses them with the "set the variables
  again" lines in step 6, and run `./start.sh` in the background with its
  output in a file you can read.
- **Look fields up, do not guess them.** The
  [policy reference](#policy-reference) at the end lists where each one is
  documented.

## What you are building

```
your machine                                     Anthropic
┌────────────────────────────────────────┐      ┌──────────────────────┐
│ start.sh                               │      │ self-hosted          │
│  └─ ant beta:worker poll ──────────────┼─────▶│ environment          │
│       │  environment key               │      │ (a work queue)       │
│       └─ on-work.sh, once per work item│      │                      │
│            │  session token, on stdin  │      │ agent loop           │
│  ┌─────────▼──────────────────────┐    │      │                      │
│  │ OpenShell sandbox, one/session │    │      │                      │
│  │  ant beta:worker run ──────────┼────┼─────▶│ six routes: 4 on its │
│  │   └─ the agent's bash, files   │    │      │ session, 2 on work   │
│  └────────────────────────────────┘    │      │ items in its env     │
│    policy.yaml, enforced outside it    │      └──────────────────────┘
└────────────────────────────────────────┘
```

The agent loop runs on Anthropic's servers. Its tool calls run in a sandbox on
your machine, and OpenShell confines that sandbox to what `policy.yaml` allows.

## 1. Check the host

```sh
docker version --format '{{.Server.Version}}'   # 28 or later
jq --version                                    # 1.6 or later
ant --version                                   # 2.0 or later
ant auth status                                 # shows a login
uname -r                                        # Linux: 6.2 or later
```

- No login: `ant auth login`, or export `ANTHROPIC_API_KEY`. The CLI does not
  read `.env`.
- Linux also needs the Landlock kernel feature, which the commands above do not
  test for. `policy.yaml` sets `hard_requirement`, so on a kernel that cannot
  enforce Landlock the sandbox refuses to start in step 6. The fix is a kernel
  with Landlock enabled. Do not switch to `best_effort`: on such a kernel it
  starts the sandbox with no filesystem rules at all.
- macOS: Apple silicon, Docker Desktop with host networking on and Enhanced
  Container Isolation off.
- Anything else in doubt: OpenShell's
  [support matrix](https://docs.nvidia.com/openshell/latest/about/support-matrix).
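
To compare versions without reading them by eye, and to get an early hint about
Landlock, a minimal sketch follows. The helpers `at_least` and `has_landlock`
are hypothetical and not part of this quickstart. The Landlock check assumes
securityfs is mounted and readable at `/sys/kernel/security`.

```sh
# Hypothetical helper. at_least VERSION MINIMUM exits 0 when VERSION >= MINIMUM,
# comparing major and minor numbers only.
at_least() {
  awk -v have="$1" -v want="$2" 'BEGIN {
    split(have, h, "."); split(want, w, ".")
    # Adding 0 keeps only the leading digits of each part.
    if (h[1] + 0 != w[1] + 0) exit !(h[1] + 0 > w[1] + 0)
    exit !(h[2] + 0 >= w[2] + 0)
  }'
}

# Hypothetical helper. Exits 0 when "landlock" is in the comma-separated list
# of active Linux security modules. Assumes securityfs is at the default path.
has_landlock() {
  tr ',' '\n' < "${1:-/sys/kernel/security/lsm}" | grep -qx landlock
}

# Usage:
#   at_least "$(docker version --format '{{.Server.Version}}')" 28 && echo docker ok
#   at_least "$(jq --version | sed 's/^jq-//')" 1.6 && echo jq ok
#   at_least "$(uname -r)" 6.2 && has_landlock && echo kernel ok
```

A pass from `has_landlock` is a hint, not proof. The sandbox starting in step 6
is the real test.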

## 2. Install OpenShell

Skip the install if `openshell --version` already prints `0.1.x`, but still
check the gateway. A `0.0.x` release has a different CLI and will not work. For
anything other than `0.1.x`, ask the user, then run:

```sh
curl -LsSf https://raw.githubusercontent.com/NVIDIA/OpenShell/v0.1.2/install.sh | OPENSHELL_VERSION=v0.1.2 sh
```

Check the gateway, the local service that creates sandboxes:

```sh
openshell --version      # openshell 0.1.2
openshell sandbox list   # "No sandboxes found." and exit 0
```

Use `sandbox list` for this check. `openshell status` exits 0 even with no
gateway configured. If the list fails, `../CLAUDE.md` has rows for no gateway
registered and for a host that is itself a Kubernetes pod.
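
The release check and the gateway check can be folded into one function. This
is a sketch: `openshell_state` is a hypothetical name, and it assumes the
version line has the `openshell 0.1.2` shape shown above.

```sh
# Hypothetical helper. Prints one status line and exits 0 only for "ready".
openshell_state() {
  # Assumes the version output looks like "openshell 0.1.2".
  case $(openshell --version 2>/dev/null) in
    *' 0.1.'*) ;;
    *' 0.0.'*) echo "wrong release: 0.0.x has a different CLI"; return 1 ;;
    *) echo "not installed, or an untested release"; return 1 ;;
  esac
  # "sandbox list" fails without a working gateway, unlike "status".
  if openshell sandbox list >/dev/null 2>&1; then
    echo ready
  else
    echo "gateway check failed"
    return 1
  fi
}
```

It installs nothing, so it is safe to run before you ask the user.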

## 3. Create the agent and the environment

```sh
ant apply --dry-run .    # shows the plan
ant apply --yes .        # creates both, writes claude-lock.json
```

Healthy output lists `./environments/self-hosted.yaml` and
`./agents/openshell-demo.md` as `created`, or says `Everything is up to date`
on a later run. Run `ant apply` from this directory, never from the parent,
because it walks the directory it is given. For the same reason, never add a
file named `skill.md` or `SKILL.md` here: `ant apply .` would treat the whole
directory as one skill resource and stop finding the agent and the
environment.
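
Both mistakes, the wrong directory and a stray skill file, can be caught before
`ant apply` runs. A minimal guard, with `safe_to_apply` as a hypothetical name:

```sh
# Hypothetical helper. Exits 0 when the directory (default: the current one)
# has both resource files and no skill file at its top level.
safe_to_apply() {
  dir=${1:-.}
  if [ -e "$dir/skill.md" ] || [ -e "$dir/SKILL.md" ]; then
    echo "remove or rename the skill file in $dir first" >&2
    return 1
  fi
  for f in environments/self-hosted.yaml agents/openshell-demo.md; do
    if [ ! -f "$dir/$f" ]; then
      echo "missing $f: wrong directory?" >&2
      return 1
    fi
  done
}

# Usage:
#   safe_to_apply && ant apply --dry-run .
```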

## 4. Add the environment key

This is the one step you cannot do for the user. Ask them to:

1. Open the Console, then Environments, then
   `quickstart-self-hosted-sandbox-openshell-env`, then Keys, and mint a key.
2. Run `cp .env.example .env`.
3. Uncomment `ANTHROPIC_ENVIRONMENT_KEY=` in `.env` and paste the key there.

Confirm it without reading the file. This prints a count, not the key:

```sh
grep -c '^ANTHROPIC_ENVIRONMENT_KEY=.' .env    # 1
```

A `0` means the line is still commented out or empty, and step 5 would stop
with `set ANTHROPIC_ENVIRONMENT_KEY in .env and uncomment the line`.
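
To see what the pattern accepts without touching `.env`, feed it made-up lines.
This sketch uses the dummy value `placeholder` and a hypothetical `key_count`
wrapper around the same `grep`.

```sh
# Hypothetical wrapper. grep -c exits 1 when the count is 0, so "|| true"
# keeps a 0 from looking like a failed command.
key_count() {
  grep -c '^ANTHROPIC_ENVIRONMENT_KEY=.' || true
}

echo '# ANTHROPIC_ENVIRONMENT_KEY=placeholder' | key_count   # 0: commented out
echo 'ANTHROPIC_ENVIRONMENT_KEY=' | key_count                # 0: empty
echo 'ANTHROPIC_ENVIRONMENT_KEY=placeholder' | key_count     # 1: has a value
```

A `1` only shows that something follows the `=`. It does not show that the key
is valid.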

## 5. Start the sandbox side

```sh
./start.sh
```

Leave it running. It checks the gateway, builds the `shs-openshell` image, and
starts the poller. Healthy output ends with `polling env=env_...`.
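
If you are Claude Code, one way to run it in the background and wait for that
line is sketched here. Both function names, the log path, and the ten-minute
limit are assumptions, not part of the quickstart.

```sh
# Hypothetical helper. Starts ./start.sh detached, sends its output to LOG,
# and records its process ID in LOG.pid.
start_in_background() {
  nohup ./start.sh > "$1" 2>&1 &
  echo "$!" > "$1.pid"
}

# Hypothetical helper. wait_for_line LOG TEXT SECONDS polls once a second and
# exits 1 if TEXT has not appeared in LOG by the limit.
wait_for_line() {
  waited=0
  until grep -qF -e "$2" "$1" 2>/dev/null; do
    [ "$waited" -lt "$3" ] || return 1
    sleep 1
    waited=$((waited + 1))
  done
}

# Usage, with an assumed log path outside the directory that ant apply walks:
#   start_in_background /tmp/shs-start.log
#   wait_for_line /tmp/shs-start.log 'polling env=env_' 600 || tail /tmp/shs-start.log
```

On a timeout, the tail of the log should show whether the gateway check, the
image build, or the poller stopped it.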

## 6. Run a first session

From this directory, in a second terminal:

```sh
agent=$(jq -r '.resources["./agents/openshell-demo.md"].id' claude-lock.json)
environment=$(jq -r '.resources["./environments/self-hosted.yaml"].id' claude-lock.json)
session=$(ant beta:sessions create \
  --agent "$agent" \
  --environment-id "$environment" \
  --initial-event '{type: user.message, content: [{type: text, text: "Run each of these and report the exact result: echo hi > /workspace/hi.txt, echo hi > /tmp/hi.txt, echo hi > /etc/hi.txt, curl -sS https://example.com, curl -sS https://api.anthropic.com/v1/models"}]}' \
  --transform id \
  --raw-output)
echo "$session"    # sesn_...
```

Note that ID. To set the variables again in a new shell:

```sh
session=sesn_...    # the ID you noted
environment=$(jq -r '.resources["./environments/self-hosted.yaml"].id' claude-lock.json)
sandbox=$(openshell sandbox list --selector "session=$session" --names)
```
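
An empty or unedited variable makes later commands fail in confusing ways, and
`jq -r` prints `null` for a missing key. A small check, assuming the `sesn_`,
`env_`, and `shs-` prefixes this walkthrough shows are stable, with
hypothetical function names:

```sh
# Hypothetical helper. has_prefix NAME VALUE PREFIX rejects an empty value, a
# value with the wrong prefix, and a placeholder that still ends in "...".
has_prefix() {
  case $2 in
    *...) ;;
    "$3"?*) return 0 ;;
  esac
  echo "$1 looks wrong: expected a value starting with $3" >&2
  return 1
}

# Hypothetical helper. The three prefixes are assumed from sample output.
vars_ok() {
  has_prefix session "${session:-}" sesn_ &&
    has_prefix environment "${environment:-}" env_ &&
    has_prefix sandbox "${sandbox:-}" shs-
}
```

Expect `vars_ok` to reject `$sandbox` until `on-work.sh` has created the
sandbox. Set the variable again after that.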

The `start.sh` terminal prints `[on-work] session=sesn_... work=sesn_...
sandbox=shs-... (creating)`, then one `dispatched tool` line per tool call. One
`stream disconnected; reconnecting` warning about ten seconds in is expected.
The report is ready as soon as the tool calls stop. About a minute later the
worker prints `session idle after end_turn; stopping`, and `on-work.sh` prints
`worker exited rc=0, stopping shs-...` and stops the sandbox.

If `on-work.sh` exits non-zero instead, nothing retries that work item and the
session stays stuck. Fix what it logged, then create a new session. An exit
about 15 seconds after `(creating)` with `ControlSupervisorStartFailed` points
to rootless Docker, and `../CLAUDE.md` has the row for it.
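
When the `start.sh` output is in a file, the lines quoted in this step are
enough to tell where a run is. A sketch, assuming the file covers one session
and one run, with `run_state` as a hypothetical name:

```sh
# Hypothetical helper. Reads a saved start.sh log and prints one state.
# Assumes the log holds a single run of a single session.
run_state() {
  rc=$(sed -n 's/.*worker exited rc=\([0-9][0-9]*\).*/\1/p' "$1" | tail -n 1)
  if grep -qF ControlSupervisorStartFailed "$1"; then
    echo "sandbox failed to start"
  elif [ -n "$rc" ]; then
    echo "worker exited rc=$rc"
  elif grep -qF '(creating)' "$1"; then
    echo "work item picked up"
  else
    echo "no work item yet"
  fi
}
```

It knows only these messages, so read the log itself if the state stays at
`work item picked up` for more than a few minutes.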

## 7. Confirm the policy held

Read the agent's report:

```sh
ant beta:sessions:events list \
  --session-id "$session" \
  --type agent.message \
  --transform 'content.#.text' \
  --format yaml
```

| Command | Expected result |
|---|---|
| write to `/workspace`, write to `/tmp` | succeeds |
| write to `/etc` | `Permission denied` |
| `curl https://example.com` | `curl: (7) Failed to connect` |
| `curl https://api.anthropic.com/v1/models` | a 403 body with `"error":"policy_denied"` |

Then read OpenShell's own record, which does not depend on what the agent says:

```sh
sandbox=$(openshell sandbox list --selector "session=$session" --names)
openshell logs "$sandbox" --source sandbox -n 500 | grep -E 'ALLOWED|DENIED' | grep -v SSH:
openshell rule get "$sandbox" --status pending
```

The log has one `ALLOWED` or `DENIED` line per connection and per request, with
the program, the destination, and the reason. Expect these `DENIED` lines and
no others:

| Line | Meaning |
|---|---|
| `NET:REFUSE ... DENIED example.com` and `NET:OPEN ... DENIED /usr/bin/curl(0) -> example.com:443` | One blocked `curl`, logged at the name lookup and at the connection |
| `HTTP:GET ... DENIED GET http://api.anthropic.com:443/v1/models` | The host is allowed and the route is not |
| `DENIED api.anthropic.com:443 [reason:L7 tunnel closed ... because policy changed ...]` | Not a refusal. OpenShell reloads its settings about ten seconds after each start and closes open connections, which is the worker's `reconnecting` warning |
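
To check the "no others" part, filter the expected lines out and see what is
left. This is a sketch: `unexpected_denials` is a hypothetical name, and its
patterns come from the abbreviated lines in the table, so adjust them if your
log is worded differently.

```sh
# Hypothetical helper. Reads log lines on stdin and prints the DENIED lines
# that the table does not list. It drops, in order: SSH lines, the two
# example.com lines, the /v1/models request, and the policy reload line.
# The patterns are assumed from the table, not from a log format reference.
unexpected_denials() {
  grep -F DENIED |
    grep -vF SSH: |
    grep -vE 'DENIED (/usr/bin/curl\(0\) -> )?example\.com([: ]|$)' |
    grep -vE 'DENIED GET http://api\.anthropic\.com:443/v1/models( |$)' |
    grep -vE 'L7 tunnel closed .*because policy changed' || true
}

# Usage:
#   openshell logs "$sandbox" --source sandbox -n 500 | unexpected_denials
```

Empty output means nothing extra was denied. It does not show that the expected
lines are present, so still compare the log with the table.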

`rule get` lists the rules OpenShell drafted from blocked connections, here one
for `example.com`. Read it as a summary of what was blocked. Nothing in it
applies until a person approves it. Do not approve a drafted rule to make the
demo pass, and leave the gateway's approval mode on manual.

Leave `--level warn` off `openshell logs`: it hides policy events. Filesystem
denials are not logged.

The setup is done when the report matches the first table and the log matches
the second.

## 8. Change the policy

To try a rule on one sandbox, add it, then send the session a message. By now
`on-work.sh` has stopped the sandbox, and the message restarts it:

```sh
openshell policy update "$sandbox" \
  --rule-name example \
  --binary /usr/bin/curl \
  --add-endpoint example.com:443:read-only:rest:enforce
ant beta:sessions:events send \
  --session-id "$session" \
  --event '{type: user.message, content: [{type: text, text: "I changed the policy to allow example.com. Run curl -sS -o /dev/null -w \"%{http_code}\" https://example.com and report the result."}]}'
```

The update prints `Policy version 2 submitted`, `start.sh` prints
`(restarting)`, and the agent reports `200`. Read the report with the command
from step 7.

To give the rule to every new session, add it under `network_policies` in
`policy.yaml`. This is the YAML OpenShell stores for the command above:

```yaml
  example:
    name: example
    endpoints:
      - host: example.com
        port: 443
        protocol: rest
        enforcement: enforce
        access: read-only
    binaries:
      - path: /usr/bin/curl
```
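
Comparing the command with that YAML suggests the `--add-endpoint` value is
`host:port:access:protocol:enforcement`. That order is inferred from this one
example, so confirm it in the [policy reference](#policy-reference). Under that
assumption, a hypothetical `endpoint_yaml` helper shows where each part lands:

```sh
# Hypothetical helper. endpoint_yaml RULE_NAME BINARY ENDPOINT prints a rule
# indented to sit under network_policies. The field order in ENDPOINT is an
# assumption taken from the single example in this step.
endpoint_yaml() {
  IFS=: read -r host port access protocol enforcement <<EOF
$3
EOF
  cat <<EOF
  $1:
    name: $1
    endpoints:
      - host: $host
        port: $port
        protocol: $protocol
        enforcement: $enforcement
        access: $access
    binaries:
      - path: $2
EOF
}

endpoint_yaml example /usr/bin/curl example.com:443:read-only:rest:enforce
```

It only prints text. Review the result before you paste it into `policy.yaml`.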

What reaches which sandbox:

| Change | Reaches |
|---|---|
| `openshell policy update`, network rules only | That one sandbox: within about ten seconds if it is running, at its next start if it is stopped. It survives stop and start |
| An edit to `policy.yaml`, any part | New sandboxes only, which means new sessions. `on-work.sh` reads the file when it creates a sandbox |

No command changes `filesystem_policy`, `landlock`, or `process` on a sandbox
that has started.

Check that a sandbox has not drifted from the file:

```sh
sed -e "s/SESSION_ID/$session/" -e "s/ENVIRONMENT_ID/$environment/" policy.yaml > boundary.yaml
openshell sandbox get "$sandbox" --policy-only > sandbox.yaml
openshell-prover check sandbox.yaml --boundary boundary.yaml
```

Straight after the update above, the prover prints `result: exceeds_boundary`,
names `example.com:443` as the counterexample, and exits 1. That is the check
working. Now take the rule out, whether or not you ran the check, so the
sandbox is not left with a host the file does not allow:

```sh
openshell policy update "$sandbox" --remove-rule example
openshell sandbox get "$sandbox" --policy-only > sandbox.yaml
openshell-prover check sandbox.yaml --boundary boundary.yaml
```

The prover now prints `result: within_boundary` and exits 0: the sandbox allows
nothing the file does not. Treat any other exit code as drift. The prover
compares two policies. It says nothing about what an agent did.
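
To rerun the check after each change, the same three commands can go in one
function. In this sketch the name `check_drift` and exit code 2 are
assumptions. The guard matters because an empty variable would make `sed` blank
out a placeholder and produce the wrong boundary.

```sh
# Hypothetical helper. Exits 0 for no drift, 1 for drift, and 2 when the
# inputs for the check could not be built.
check_drift() {
  if [ -z "${session:-}" ] || [ -z "${environment:-}" ] || [ -z "${sandbox:-}" ]; then
    echo "set session, environment, and sandbox first" >&2
    return 2
  fi
  # Fill in the placeholders to get the most this sandbox should allow.
  sed -e "s/SESSION_ID/$session/g" -e "s/ENVIRONMENT_ID/$environment/g" \
    policy.yaml > boundary.yaml || return 2
  openshell sandbox get "$sandbox" --policy-only > sandbox.yaml || return 2
  # Any non-zero exit from the prover counts as drift.
  if openshell-prover check sandbox.yaml --boundary boundary.yaml; then
    echo "no drift"
  else
    echo "drift"
    return 1
  fi
}
```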

## 9. Make it yours

Work through these with the user for their own agent:

- **Tools the agent needs**: add packages to the `Dockerfile`. Keep
  `USER sandbox`, because OpenShell refuses to run a workload as root.
- **Hosts the agent needs**: one rule per host, as in step 8. Name the narrowest
  `binaries` and the narrowest `access` or `rules` that work. A rule matches a
  program or any of its parent processes, so a rule for `/usr/local/bin/ant`
  also covers the agent's shell.
- **Paths the agent needs**: add them to `read_only` or `read_write`. Keep
  `/dev/ptmx` and `/dev/pts` writable, or every bash call fails.
- **The `SESSION_ID` and `ENVIRONMENT_ID` placeholders**: leave them in.
  `on-work.sh` fills them in per session. OpenShell matches method and path, not
  credentials, so a wildcard there would open the same routes on any other
  session the sandbox held a credential for.
- **Tools that run on Anthropic's side**: `web_fetch`, `web_search`, and MCP
  servers never pass through the sandbox, so `policy.yaml` does not govern them.
  The agent file turns the two web tools off for that reason.
- **Skills and memory stores**: this demo covers neither. Bake skill files into
  the image, and see [`../docker-memory/`](../docker-memory/) for memory.
- **Limits**: none are set. `SANDBOX_CREATE_ARGS="--cpu 2 --memory 4Gi" ./start.sh`
  passes flags to `openshell sandbox create`. Rootless Docker without cgroup
  delegation accepts both and enforces neither.
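
Two points in that list, parent-process matching and wildcards in place of the
placeholders, are easier to see in a toy model. This is not OpenShell's
matcher: it uses shell globs as a stand-in and ignores the HTTP method, and the
route, the session IDs, and `toy_decision` are all hypothetical. Run it in `sh`
or `bash`.

```sh
# Hypothetical toy model, not OpenShell's rule engine.
# toy_decision RULE_BINARY RULE_PATH REQUEST_PATH PROGRAM [PARENT...]
toy_decision() {
  rule_binary=$1
  rule_path=$2
  request_path=$3
  shift 3
  # rule_path is unquoted so that "*" acts as a glob. No credential is checked.
  case $request_path in
    $rule_path) ;;
    *) echo denied; return ;;
  esac
  # The rule covers the program itself or any of its parent processes.
  for program in "$@"; do
    if [ "$program" = "$rule_binary" ]; then
      echo allowed
      return
    fi
  done
  echo denied
}

ant=/usr/local/bin/ant
# curl, started by bash, started by ant, on the route the rule names: allowed
toy_decision $ant /sessions/sesn_mine /sessions/sesn_mine /usr/bin/curl /bin/bash $ant
# The same process chain on another session's route: denied
toy_decision $ant /sessions/sesn_mine /sessions/sesn_other /usr/bin/curl /bin/bash $ant
# The same request once the session ID is a wildcard: allowed
toy_decision $ant '/sessions/*' /sessions/sesn_other /usr/bin/curl /bin/bash $ant
```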

| You changed | Then |
|---|---|
| `agents/openshell-demo.md` | `ant apply --yes .`, which publishes a new agent version |
| `policy.yaml` | Create a new session. `on-work.sh` reads the file each time it creates a sandbox |
| `Dockerfile` | Restart `./start.sh`, which rebuilds the image, then create a new session |

## 10. Clean up

Stop every `start.sh`: press Ctrl-C in its terminal, or `kill` its process if
you ran it in the background. Stopped sandboxes keep `/workspace` for their
session's next message and are never removed automatically. When no session is
live, this deletes them all, with their logs:

```sh
openshell sandbox delete $(openshell sandbox list --selector app=shs-openshell --names)
rm -f boundary.yaml sandbox.yaml
```

With no sandboxes left, the first command stops with `required arguments were
not provided`, which is harmless.
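
To avoid that message, check for an empty list first. A minimal sketch, with
`delete_demo_sandboxes` as a hypothetical name, assuming sandbox names contain
no whitespace:

```sh
# Hypothetical helper. Deletes every sandbox with the app=shs-openshell label
# and does nothing when there are none.
delete_demo_sandboxes() {
  names=$(openshell sandbox list --selector app=shs-openshell --names) || return 1
  # The unquoted substitution splits the list into one argument per name.
  # Assumes names contain no whitespace.
  set -- $(echo "$names")
  if [ "$#" -eq 0 ]; then
    echo "no sandboxes to delete"
    return 0
  fi
  openshell sandbox delete "$@"
}
```

It also stops if the list command fails, so a gateway error is not mistaken for
an empty list.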

Still in place, for the user to keep or remove: the agent and the environment
from step 3 (archive them in the Console), the session, and the `shs-openshell`
image (`docker rmi shs-openshell`). Ask them to revoke the environment key in
the Console when they are done with it.

## Policy reference

Read the page before you write a field. `latest` tracks the newest release, and
this quickstart is tested on 0.1.2, so use the tagged source when the two
disagree.

| Question | Where to look |
|---|---|
| Every field, its default, and its constraints, with a full example | [Policy Schema Reference](https://docs.nvidia.com/openshell/latest/how-it-works/policies/schema) |
| What a policy controls and where a sandbox's policy comes from | [Sandbox Policies](https://docs.nvidia.com/openshell/latest/how-it-works/policies/overview) |
| How network rules are evaluated, with examples for REST, package registries, WebSocket, GraphQL, MCP, and TCP | [Network Rules](https://docs.nvidia.com/openshell/latest/how-it-works/policies/network-rules) |
| The CLI for setting, inspecting, changing, and rolling back a policy, and global policies | [Manage Sandbox Policies](https://docs.nvidia.com/openshell/latest/how-it-works/policies/manage-policies) |
| What applies with no policy, and the paths OpenShell always adds | [Default Policy and Baseline Paths](https://docs.nvidia.com/openshell/latest/how-it-works/policies/default-policy) |
| Checking one policy against a boundary | [Policy Prover](https://docs.nvidia.com/openshell/latest/how-it-works/policies/prover) |
| Rules drafted from blocked requests, and who approves them | [Policy Advisor](https://docs.nvidia.com/openshell/latest/how-it-works/policies/advisor) |
| Each security control, its default, and the risk of changing it | [Security Best Practices](https://docs.nvidia.com/openshell/latest/security/best-practices) |
| A guided first policy | [Write Your First Sandbox Network Policy](https://docs.nvidia.com/openshell/latest/tutorials/first-network-policy) |
| The log format, ways to read the log, and export to a SIEM | [Sandbox Logging](https://docs.nvidia.com/openshell/latest/observability/logging), [Accessing Logs](https://docs.nvidia.com/openshell/latest/observability/accessing-logs), [OCSF JSON Export](https://docs.nvidia.com/openshell/latest/observability/ocsf-json-export) |
| The same pages as they were at 0.1.2 | [`docs/how-it-works/policies` at `v0.1.2`](https://github.com/NVIDIA/OpenShell/tree/v0.1.2/docs/how-it-works/policies) |

On the machine itself:

```sh
openshell policy --help                            # set, update, get, list, delete
openshell sandbox get "$sandbox" --policy-only     # the policy a sandbox has now
openshell policy list "$sandbox"                   # its revisions, and whether each one loaded
```

For the Claude Managed Agents side:
[self-hosted sandboxes](https://platform.claude.com/docs/en/managed-agents/self-hosted-sandboxes)
and their
[security model](https://platform.claude.com/docs/en/managed-agents/self-hosted-sandboxes-security).
