# Vercel: one Sandbox per session, started by a webhook

Run managed-agent sessions in [Vercel Sandboxes](https://vercel.com/docs/vercel-sandbox).
A Vercel Function (`api/webhook.ts`) receives Anthropic's
`session.status_run_started` webhook, verifies it with
`client.beta.webhooks.unwrap()`, and drains the self-hosted environment's work
queue. For each session it claims, the function acks the work item, creates a
Vercel Sandbox, uploads `runner/runner.mjs`, and starts it detached. The runner
is the TypeScript SDK's `EnvironmentWorker.handleItem()`, running the default
toolset (`bash`, `read`, `write`, `edit`, `glob`, `grep`) against the sandbox's
real filesystem.

The webhook is only a wake-up signal. Each delivery drains whatever is queued
(25 items at most), so one delivery also picks up work whose own delivery was
missed. A bad work item is logged and skipped, so it cannot wedge the rest of
the queue.
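
A minimal sketch of that drain loop, to show why one bad item cannot block the
others. `WorkItem`, `WorkQueue`, `drain`, and `startSandbox` are hypothetical
stand-ins, not the SDK's API or the code in `api/webhook.ts`. The 25-item cap
comes from the "How it works" table.

```ts
// Hypothetical shapes standing in for the SDK's work-queue calls.
interface WorkItem {
  id: string;
}

interface WorkQueue {
  poll(): Promise<WorkItem | null>; // assumption: null once the queue is empty
  ack(item: WorkItem): Promise<void>;
}

const MAX_ITEMS = 25; // most items one delivery will process

async function drain(
  queue: WorkQueue,
  startSandbox: (item: WorkItem) => Promise<void>, // hypothetical helper
): Promise<{ started: string[]; skipped: string[] }> {
  const started: string[] = [];
  const skipped: string[] = [];
  for (let n = 0; n < MAX_ITEMS; n++) {
    const item = await queue.poll();
    if (item === null) break; // nothing left to claim
    try {
      await queue.ack(item);
      await startSandbox(item);
      started.push(item.id);
    } catch (err) {
      // Catch per item: log this one and keep draining the rest.
      console.error("skipping work item", item.id, err);
      skipped.push(item.id);
    }
  }
  return { started, skipped };
}
```

The loop never reads the webhook payload, so it does not matter which session's
event woke the function.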

## Where the key lives

The environment key stays in the function. The agent in the Sandbox runs
arbitrary bash, so it can read whatever the Sandbox holds. The Sandbox
therefore gets the work item's per-session `secret` and nothing else. The
sessions token inside that secret is scoped to one session, so a leaked token
cannot claim another session's work.

Some environments do not issue per-session secrets. The function refuses a work
item with no secret: it force-stops the item and logs `REFUSED`. To run such an
item anyway, with the environment key inside the Sandbox, set
`ALLOW_ENVIRONMENT_KEY_IN_SANDBOX=true` with `vercel env add`. Do that only when
every session in the environment trusts every other.
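
The decision can be sketched as a small pure function. `Credential` and
`pickCredential` are hypothetical names.

```ts
// Hypothetical type: which credential, if any, goes into the Sandbox.
type Credential =
  | { kind: "session-secret"; value: string }
  | { kind: "environment-key"; value: string }
  | { kind: "refused" };

function pickCredential(
  secret: string | null | undefined,
  env: Record<string, string | undefined>,
): Credential {
  // The Sandbox gets the work item's per-session secret.
  if (secret) return { kind: "session-secret", value: secret };

  // No secret: ALLOW_ENVIRONMENT_KEY_IN_SANDBOX=true opts in to sharing the key.
  const key = env.ANTHROPIC_ENVIRONMENT_KEY;
  if (env.ALLOW_ENVIRONMENT_KEY_IN_SANDBOX === "true" && key) {
    return { kind: "environment-key", value: key };
  }

  // The caller force-stops the item and logs REFUSED.
  return { kind: "refused" };
}
```

Refusing is the fall-through case, so an unset flag keeps the
environment key out of the Sandbox.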

## How to use it

Needs Node 20+, the [Vercel CLI](https://vercel.com/docs/cli) (`npm i -g vercel`),
the [`ant` CLI](https://platform.claude.com/docs/en/cli-sdks-libraries/cli/quickstart)
2.0 or later, and `jq`. Run `ant auth login` once, or export
`ANTHROPIC_API_KEY` in your shell.

One-time setup, from `managed-agents/self-hosted-sandboxes/webhook-demo/`:

```sh
ant apply .          # creates the self-hosted environment + demo agent, records their IDs in claude-lock.json
jq -r '.resources["./environments/webhook-demo.yaml"].id' claude-lock.json    # the env_... ID the next step needs
# Mint a key for that environment in the Console (Environments -> it -> Keys)
```

[`ant apply`](https://platform.claude.com/docs/en/cli-sdks-libraries/cli/apply)
reads the agent from `agents/webhook-demo.md` and the environment from
`environments/webhook-demo.yaml`, shows the plan, and creates both once you
approve. The five webhook-started providers share that one directory, so run
the command only once, no matter which of them you deploy.

Deploy:

```sh
cd vercel
npm install
vercel link
vercel env add ANTHROPIC_ENVIRONMENT_ID     # the env_... ID from the setup step
vercel env add ANTHROPIC_ENVIRONMENT_KEY
vercel env add ANTHROPIC_WEBHOOK_SECRET     # any placeholder for now
vercel deploy --prod                        # prints https://<project>.vercel.app
```

Register `https://<project>.vercel.app/api/webhook` in the Console (Manage ->
Webhooks) for the event `session.status_run_started`, in the same workspace as
the environment. Copy the `whsec_...` secret it issues, then:

```sh
vercel env rm ANTHROPIC_WEBHOOK_SECRET production
vercel env add ANTHROPIC_WEBHOOK_SECRET production
vercel deploy --prod
```

Test from this directory. The lockfile keys each resource's ID by the file that
declares the resource:

```sh
lock=../webhook-demo/claude-lock.json
agent=$(jq -r '.resources["./agents/webhook-demo.md"].id' "$lock")
environment=$(jq -r '.resources["./environments/webhook-demo.yaml"].id' "$lock")
ant beta:sessions create --agent "$agent" --environment-id "$environment" \
  --initial-event '{type: user.message, content: [{type: text, text: "Which tools do you have? Try each one."}]}'
vercel logs <project>.vercel.app
# [webhook] event=session.status_run_started session_id=...
# [webhook] acked work=... session=... sandbox=sbx_... (created)
```

The Sandbox's own output (the `[runner]` lines, starting with
`credential=per-session token`) shows under the project's Observability ->
Sandboxes tab. The function also copies the runner's first 30 seconds of output
into its own log, so a crash on start is visible from `vercel logs` alone.

## Using the worker as a library

`client.beta.environments.work.worker(...)` composes the whole loop: poll, set
up the workdir and download the session agent's skills, run the tools while
heartbeating the work-item lease, force-stop on exit, and repeat. `.run()` is
the long-lived form, for your own poller process:

```ts
import Anthropic from "@anthropic-ai/sdk";

const environmentKey = process.env.ANTHROPIC_ENVIRONMENT_KEY!;
const client = new Anthropic({ authToken: environmentKey });
// Abort the worker's signal when the process is asked to shut down.
const ctrl = new AbortController();
process.once("SIGTERM", () => ctrl.abort());

await client.beta.environments.work
  .worker({
    environmentId: process.env.ANTHROPIC_ENVIRONMENT_ID!,
    environmentKey,
    workdir: "/workspace",
    signal: ctrl.signal,
  })
  .run();
```

`.handleItem()` is the per-item form that `runner/runner.mjs` uses. It reads the
`ANTHROPIC_*` env vars and services a single work item that another process
(here, the function) has already claimed.

`worker(...)` accepts the same tool type as `client.beta.messages.toolRunner`,
so you can filter or extend the defaults. `tools` is a factory called once per
claimed session with that session's tool context:

```ts
import { betaZodTool } from "@anthropic-ai/sdk/helpers/beta/zod";
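import { betaAgentToolset20260401 } from "@anthropic-ai/sdk/tools/agent-toolset/node";
import { z } from "zod";

const myZodTool = betaZodTool({ // hypothetical example tool, replace with your own
  name: "shout", description: "Returns the text in upper case",
  inputSchema: z.object({ text: z.string() }),
  run: async ({ text }) => text.toUpperCase(),
});

client.beta.environments.work.worker({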
  // ...
  tools: (ctx) => [...betaAgentToolset20260401(ctx).filter((t) => t.name !== "grep"), myZodTool],
});
```

## How it works

| File | What it does |
|---|---|
| `api/webhook.ts` | Only `POST` is exported. 1 MiB body cap, signature check, then poll → ack until the queue is empty (25 items at most). Skips any work item whose environment or ID shape is wrong. |
| `runner/runner.mjs` | Decodes the sessions token from `ANTHROPIC_WORK_SECRET`, builds the client with it, and calls `handleItem()`. |
| `vercel.json` | `maxDuration: 60` for the function, and `includeFiles` so the runner source ships with it. |
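
One way to enforce the 1 MiB body cap is to count bytes while streaming, so an
oversized request is dropped before the signature check. This is a sketch:
`readCapped` is a hypothetical helper, and it assumes the request body is
available as an async iterable of byte chunks.

```ts
const MAX_BODY_BYTES = 1024 * 1024; // 1 MiB

// Hypothetical helper: returns the raw body text, or null if it is too large.
async function readCapped(
  chunks: AsyncIterable<Uint8Array>, // assumption: the request body stream
  limit: number = MAX_BODY_BYTES,
): Promise<string | null> {
  const decoder = new TextDecoder();
  let size = 0;
  let text = "";
  for await (const chunk of chunks) {
    size += chunk.byteLength;
    if (size > limit) return null; // stop reading as soon as the cap is passed
    // stream: true keeps a multi-byte character split across chunks intact
    text += decoder.decode(chunk, { stream: true });
  }
  return text + decoder.decode(); // flush any buffered bytes
}
```

The helper returns unparsed text on the assumption that the signature covers
the raw body, which parsing and re-serializing the JSON could change.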

Both the function and the in-sandbox `npm install` use
`@anthropic-ai/sdk ^1.0.0`, so the worker API inside the sandbox matches the
one the function was built against.

- **Cold start.** `Sandbox.create()`, `writeFiles()`, and `npm install` take 15
  to 25 seconds before the function responds. The runner itself is detached. To
  cut about 10 seconds from cold start, bundle `runner/runner.mjs` with esbuild
  and upload the bundle.
- **Sandbox reuse.** Vercel Sandbox has no tag or get-by-name API, so reuse
  needs external state. With a [Vercel KV](https://vercel.com/storage/kv) store
  attached (`KV_REST_API_URL` and `KV_REST_API_TOKEN` set), the function
  records `session_id → sandbox_id`, reuses a running sandbox on the next
  `run_started`, and calls `extendTimeout()` so an active session keeps its VM
  across turns. Without KV, every delivery creates a fresh sandbox.
  `SessionToolRunner` deduplicates tool calls, so a duplicate runner is
  wasteful, not wrong.
- **Working directories.** The function creates `/mnt/session` and `/workspace`
  when the sandbox starts and uses `/workspace` as the workdir, like the other
  variants. They are plain directories, not persistent volumes: Vercel Sandbox
  has no volume API, so the working tree is gone when the sandbox stops.
- **Egress.** The sandbox's network policy allows the Anthropic API host and
  `registry.npmjs.org`. Add hosts your tools need in `Sandbox.create()`.
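
The sandbox-reuse rule can be sketched as a lookup with a fallback. `Kv`,
`Sandboxes`, `SandboxHandle`, and `sandboxFor` are hypothetical wrappers, not
the Vercel SDK's types. `extend()` stands in for the `extendTimeout()` call, and
using the bare session ID as the KV key is an assumption.

```ts
// Hypothetical wrappers around the KV store and the Sandbox SDK.
interface Kv {
  get(key: string): Promise<string | null>;
  set(key: string, value: string): Promise<void>;
}

interface SandboxHandle {
  id: string;
  running: boolean;
  extend(): Promise<void>; // stands in for extendTimeout()
}

interface Sandboxes {
  create(): Promise<SandboxHandle>;
  get(id: string): Promise<SandboxHandle | null>; // assumption: null if gone
}

async function sandboxFor(
  sessionId: string,
  sandboxes: Sandboxes,
  kv: Kv | null, // null when no KV store is attached
): Promise<{ sandbox: SandboxHandle; reused: boolean }> {
  const knownId = kv ? await kv.get(sessionId) : null;
  const known = knownId ? await sandboxes.get(knownId) : null;
  if (known && known.running) {
    await known.extend(); // keep the VM alive for this turn
    return { sandbox: known, reused: true };
  }
  // No KV, no record, or a stopped sandbox: start fresh and record the new ID.
  const sandbox = await sandboxes.create();
  if (kv) await kv.set(sessionId, sandbox.id);
  return { sandbox, reused: false };
}
```

The get-then-set is not atomic, so two concurrent calls for one session can
both create a sandbox. That is the "wasteful, not wrong" case.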

Deliveries are deduplicated by event ID in the function instance's memory, with
"handled" and "in flight" tracked separately. That is best effort, because
Vercel may serve a retry from another instance. Correctness does not depend on
it: claiming a work item is atomic on the server.
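
A minimal sketch of a two-set scheme. `DeliveryDedup` and its methods are
hypothetical. In this sketch, a failed
attempt releases its event ID so a retry can run.

```ts
// Hypothetical in-memory dedup, scoped to one function instance.
class DeliveryDedup {
  private readonly handled = new Set<string>();
  private readonly inFlight = new Set<string>();

  /** Returns false if the event is already done or is being processed now. */
  begin(eventId: string): boolean {
    if (this.handled.has(eventId) || this.inFlight.has(eventId)) return false;
    this.inFlight.add(eventId);
    return true;
  }

  /** This sketch marks only a successful attempt as handled. */
  finish(eventId: string, ok: boolean): void {
    this.inFlight.delete(eventId);
    if (ok) this.handled.add(eventId);
  }
}
```

With a single "seen" set, a delivery that failed halfway would suppress its own
retry. The `handled` set here grows without bound, so a long-lived instance
would want to cap or expire it.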

Anyone who can create a session in your workspace with this `environment_id`
gets a Sandbox on your Vercel bill. The environment is the unit of trust.
