# The shared agent and environment for the webhook-started providers

`cloudflare-containers/`, `cloudflare-worker/`, `daytona/`, `modal/`, and
`vercel/` all run the same demo agent against the same self-hosted
environment. Both are declared here, once:

- [`agents/webhook-demo.md`](agents/webhook-demo.md) is the agent. The
  frontmatter is its configuration and the prose is its system prompt.
- [`environments/webhook-demo.yaml`](environments/webhook-demo.yaml) is the
  self-hosted environment, a work queue that the provider you deploy drains.

Create both from this directory. You need the
[`ant` CLI](https://platform.claude.com/docs/en/cli-sdks-libraries/cli/quickstart)
2.0 or later and `jq`:

```sh
ant apply .          # shows the plan, creates both once you approve, records their IDs in claude-lock.json
jq -r '.resources["./environments/webhook-demo.yaml"].id' claude-lock.json    # the env_... ID a provider needs
```

Then follow the README of the provider you are deploying. Each one tells you
where that `env_...` ID goes and how to start a test session.
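
If you script the ID lookup, note that `jq -r` prints `null` and exits
successfully when the key is missing. A minimal sketch that fails instead,
assuming the lockfile layout that the `jq` filter above reads. `env_id` is a
hypothetical helper name, not part of the `ant` CLI:

```sh
# Hypothetical helper: print the env_... ID recorded in a lockfile.
# The lockfile path defaults to claude-lock.json in the current directory.
env_id() {
  lockfile=${1:-claude-lock.json}
  # -e makes jq exit non-zero when the result is null; a missing file also fails.
  id=$(jq -er '.resources["./environments/webhook-demo.yaml"].id' "$lockfile") || {
    echo "no environment ID in $lockfile; run 'ant apply .' first" >&2
    return 1
  }
  printf '%s\n' "$id"
}
```

For example, `id=$(env_id) || exit 1` stops a deploy script before it hands a
provider the literal string `null`.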

To change the agent later, edit its file and run `ant apply .` again. That
publishes a new version of the same agent rather than creating a second one,
because `claude-lock.json` records which resources these files became. This
repository ignores the lockfile, since every reader creates their own
resources. In a project of your own, commit it.
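
One way to confirm that a re-apply updated the existing agent is to compare
its recorded ID before and after. This is a sketch under two assumptions: that
the lockfile keys the agent as `./agents/webhook-demo.md`, mirroring the
environment's key, and that the ID stays the same across versions.
`reapply_agent` is a hypothetical helper name:

```sh
# Hypothetical helper: re-apply, then check that the agent ID did not change.
reapply_agent() {
  # Assumption: the agent's key mirrors the environment's key in the lockfile.
  filter='.resources["./agents/webhook-demo.md"].id'
  # Stop before applying if the lockfile has no record of this agent.
  before=$(jq -er "$filter" claude-lock.json) || return 1
  ant apply . || return 1
  after=$(jq -er "$filter" claude-lock.json) || return 1
  # Assumption: a new version of the same agent keeps its ID.
  if [ "$before" != "$after" ]; then
    echo "agent ID changed: $before -> $after" >&2
    return 1
  fi
  echo "same agent: $after"
}
```

Run it from this directory after editing `agents/webhook-demo.md`.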

## Run it from here, not from the parent directory

`ant apply` walks the directory it is given. Run from
`self-hosted-sandboxes/`, it would also create the agents and environments
that `docker/`, `docker-memory/`, `archil/`, and `openshell/` declare. It
would also leave `claude-lock.json` in that parent directory, and `ant apply`
finds a lockfile in any directory above the one it runs from. Every demo under
`self-hosted-sandboxes/` would then record its IDs in that parent lockfile,
where the demo's own `start.sh` does not look.
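
To check for such a stray lockfile before applying, you can walk upward
yourself. A minimal sketch, not the CLI's own lookup code, assuming the search
continues all the way to `/`. `lockfiles_above` is a hypothetical helper name:

```sh
# Hypothetical helper: list every claude-lock.json strictly above a directory,
# nearest first. The directory defaults to the current one.
lockfiles_above() {
  dir=$(cd "${1:-.}" && pwd -P) || return 1
  # Assumption: the search continues up to the filesystem root.
  while [ "$dir" != / ]; do
    dir=$(dirname "$dir")
    if [ -f "$dir/claude-lock.json" ]; then
      # ${dir%/} avoids a double slash when dir is the root.
      printf '%s\n' "${dir%/}/claude-lock.json"
    fi
  done
}
```

Run `lockfiles_above` from this directory. No output means no parent directory
holds a lockfile.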
