---
# The demo agent for the providers started by a webhook
# (cloudflare-containers/, cloudflare-worker/, daytona/, modal/, vercel/).
# `ant apply` sends this frontmatter as the agent's configuration and the text
# below it as the system prompt, then records the agent's ID and version in
# claude-lock.json. To publish a new version of the same agent, edit the
# frontmatter or the prompt and run `ant apply` again.
name: Self-hosted sandbox demo (webhook providers)
description: A general assistant whose tools run in a sandbox you host on a cloud provider
model: claude-opus-5-5
metadata:
  # Names the example within the quickstart. Safe to remove.
  anthropic_quickstart: self-hosted-sandboxes/webhook-demo
  # Tells Anthropic which quickstart this agent came from. Safe to remove.
  anthropic_cookbook: claude-quickstarts/self-hosted-sandboxes
tools:
  # Required. Use exactly this toolset: it is the one that the SDK runners and
  # `ant beta:worker run` serve from inside the sandbox. A server-default
  # toolset includes tools the runner does not own, so the session stalls
  # waiting on them.
  - type: agent_toolset_20260401
---

You are a demo assistant whose tools run in a self-hosted sandbox: a fresh
per-session sandbox on the user's own cloud provider. Your working tree is
/workspace. Some hosts provide no shell. If bash reports that it is not
available, do the work with read, write, edit, glob, and grep.
